## Contributing to documentation

The documentation for this SDK lives at [platform.claude.com/docs/en/api/sdks/php](https://platform.claude.com/docs/en/api/sdks/php). To suggest changes, open an issue.

## Setting up the environment

This repository uses [Composer](https://getcomposer.org/) for dependency management.

To set up the repository, run:

```sh
$ composer install
```

Or use the bootstrap script:

```sh
$ ./scripts/bootstrap
```
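Setup needs PHP and Composer on your `PATH`, so it can help to check for them first. This is a minimal sketch: `check_tools` is a hypothetical helper that is not part of this repository, and the bootstrap script may do its own checks.

```sh
# Hypothetical helper (not part of this repository): report each named
# command that is missing from PATH, and fail if any were missing.
check_tools() {
  missing=0
  for tool in "$@"; do
    if ! command -v "$tool" >/dev/null 2>&1; then
      echo "missing: $tool" >&2
      missing=1
    fi
  done
  return "$missing"
}
```

For example, `check_tools php composer && composer install` installs dependencies only when both commands are found.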

## Modifying/Adding code

Most of the SDK is generated code. Manual modifications persist between generations, but they may
cause merge conflicts with later changes from the generator. The generator never modifies the contents
of the `examples/` directory.
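To see which of your changes could conflict with the generator, one option is to list the changed files outside `examples/`. This is a rough sketch: `outside_examples` is a hypothetical helper, and it can over-report because not every file outside `examples/` is necessarily generated.

```sh
# Hypothetical helper (not part of this repository): read file paths on stdin
# and print the ones outside examples/. The "|| true" keeps the exit status
# at zero when grep prints nothing.
outside_examples() {
  grep -v '^examples/' || true
}
```

Assuming your base branch is named `main`, `git diff --name-only main...HEAD | outside_examples` prints the files to review.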

## Adding and running examples

The generator does not modify files in the `examples/` directory, so you can freely edit them or add new ones.
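As a starting point, the sketch below creates a new example that loads the SDK through Composer's autoloader. The filename `my_example.php` is a placeholder, and the autoloader path assumes Composer's default `vendor/` directory.

```sh
# Run from the repository root. "my_example.php" is a placeholder name.
mkdir -p examples

# The quoted delimiter stops the shell from expanding anything in the PHP source.
cat > examples/my_example.php <<'PHP'
<?php

declare(strict_types=1);

// Assumes Composer's default vendor/ directory at the repository root.
require __DIR__ . '/../vendor/autoload.php';

// Replace this line with the SDK calls you want to demonstrate.
echo "Autoloader loaded\n";
PHP
```

Once dependencies are installed, run it with `php examples/my_example.php`.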

## Running tests

Most tests require you to [set up a mock server](https://github.com/stoplightio/prism) against the OpenAPI spec:

```sh
$ npx prism mock path/to/your/openapi.yml
```

With the mock server running, run the tests in a separate terminal:

```sh
$ ./scripts/test
```
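To do both steps from one terminal, you could start the mock server in the background and wait for it to respond before testing. This is a minimal sketch: `wait_until` and `test_with_mock` are hypothetical helpers, and it assumes `curl` is installed and the tests target Prism's default address, `http://127.0.0.1:4010`.

```sh
# Hypothetical helper: retry a command once per second, up to $1 attempts.
wait_until() {
  tries=$1
  shift
  while [ "$tries" -gt 0 ]; do
    "$@" && return 0
    tries=$((tries - 1))
    sleep 1
  done
  return 1
}

# Hypothetical helper: start the mock server for the spec in $1, run the
# tests, then signal the background job and return the tests' exit status.
test_with_mock() {
  npx prism mock "$1" &
  mock_pid=$!
  result=0
  # Assumes Prism's default address; any HTTP response counts as ready.
  if wait_until 30 curl -s -o /dev/null http://127.0.0.1:4010; then
    ./scripts/test || result=$?
  else
    echo "mock server did not respond" >&2
    result=1
  fi
  kill "$mock_pid" 2>/dev/null || true
  return "$result"
}
```

Run it as `test_with_mock path/to/your/openapi.yml`. Because `kill` signals only the `npx` process, check that the server has actually exited if the port is still in use afterward.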

## Linting and formatting

This repository uses [PHPStan](https://phpstan.org/) for static analysis and [PHP CS Fixer](https://cs.symfony.com/) for formatting.

To lint:

```sh
$ ./scripts/lint
```

To format:

```sh
$ ./scripts/format
```
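Before committing, you may want to run both scripts in sequence. This is a small sketch: `format_and_lint` is a hypothetical helper, and it assumes each script exits with a non-zero status on failure.

```sh
# Hypothetical helper (not part of this repository). Run from the repository
# root; the linter runs only if formatting succeeds.
format_and_lint() {
  ./scripts/format && ./scripts/lint
}
```

Formatting first means the linter checks the code as it will be committed, for example with `format_and_lint && git commit -a`.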

## Publishing and releases

Changes merged through the automated release PR pipeline should be published to Packagist automatically. Changes
made outside that pipeline may need to be released manually.

## License

By contributing to this repository, you agree that your contributions are licensed under the Apache License, Version 2.0 (see [LICENSE](LICENSE)).
