# Anthropic SDK for PHP

[![Packagist Version](https://img.shields.io/packagist/v/anthropic-ai/sdk.svg)](https://packagist.org/packages/anthropic-ai/sdk)

The Anthropic SDK for PHP provides access to the [Claude API](https://docs.anthropic.com/en/api/) from PHP applications.

## Documentation

Full documentation is available at **[platform.claude.com/docs/en/api/sdks/php](https://platform.claude.com/docs/en/api/sdks/php)**.

## Installation

<!-- x-release-please-start-version -->

```sh
composer require "anthropic-ai/sdk:^1.25.0"
```

<!-- x-release-please-end -->

The SDK needs a [PSR-18](https://www.php-fig.org/psr/psr-18/) HTTP client. If your project doesn't already have one, add Guzzle, which implements PSR-18 as of version 7:

```sh
composer require guzzlehttp/guzzle
```
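
In a setup script, you may want this step to be safe to re-run. The following is a minimal sketch, assuming Composer's default `vendor/` directory; `ensure_guzzle` is a hypothetical helper, not part of the SDK or Composer. It looks only for Guzzle, so skip it if you already use a different PSR-18 client.

```sh
# Hypothetical helper: installs Guzzle only when it is missing.
# Assumes the default Composer layout, with packages under ./vendor.
ensure_guzzle() {
  if [ -d vendor/guzzlehttp/guzzle ]; then
    echo "Guzzle is already installed"
  else
    composer require guzzlehttp/guzzle
  fi
}

# Usage, from the project root:
#   ensure_guzzle
```

The check tests only for the package directory and does not verify which Guzzle version is installed.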

## Getting started

```php
<?php

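use Anthropic\Client;
use Anthropic\Messages\Model;

// Load Composer's autoloader (assumes this file sits in the project root).
require __DIR__ . '/vendor/autoload.php';

// Read the key from the environment; the fallback string is only a placeholder.
$client = new Client(
  apiKey: getenv('ANTHROPIC_API_KEY') ?: 'my-anthropic-api-key',
);

// Send a single user message and cap the response at 1024 tokens.
$message = $client->messages->create(
  maxTokens: 1024,
  messages: [['role' => 'user', 'content' => 'Hello, Claude']],
  model: Model::CLAUDE_OPUS_5_6,
);

// Print the content of the response.
var_dump($message->content);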
```
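
The script falls back to a placeholder key when `ANTHROPIC_API_KEY` is unset, so it can help to fail early instead. One way to run it is sketched below, assuming you saved it as `example.php` (a hypothetical file name) and that it loads Composer's `vendor/autoload.php`; `run_example` is a hypothetical helper, not part of the SDK.

```sh
# Hypothetical helper: runs a PHP script only when the API key is exported.
run_example() {
  # printenv sees only exported variables, which is what the php child process inherits.
  if [ -z "$(printenv ANTHROPIC_API_KEY)" ]; then
    echo "ANTHROPIC_API_KEY is not exported" >&2
    return 1
  fi
  # example.php is an assumed default file name.
  php "${1:-example.php}"
}

# Usage:
#   export ANTHROPIC_API_KEY="your-api-key"
#   run_example example.php
```

Keeping the key in the environment rather than in the source file also keeps it out of version control.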

## Requirements

PHP 8.1.0 or later.
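
To check a local interpreter against this minimum, a minimal sketch is shown here. It assumes `major.minor.patch` version strings, and `meets_min_php` is a hypothetical helper, not part of the SDK.

```sh
# Hypothetical helper: succeeds when the given version is 8.1.0 or newer.
meets_min_php() {
  min="8.1.0"
  # Sort both versions numerically, field by field, and take the lower one.
  lowest=$(printf '%s\n%s\n' "$min" "$1" | sort -t. -k1,1n -k2,2n -k3,3n | head -n 1)
  [ "$lowest" = "$min" ]
}

# Ask the php binary on PATH for its version; empty if php is missing.
version=$(php -r 'echo PHP_VERSION;' 2>/dev/null || true)

if [ -z "$version" ]; then
  echo "php was not found on PATH"
elif meets_min_php "$version"; then
  echo "PHP $version meets the requirement"
else
  echo "PHP $version is too old"
fi
```

Comparing each field numerically avoids the pitfall of plain string comparison, where `10.0.0` would sort before `8.1.0`.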

## Contributing

See [CONTRIBUTING.md](./CONTRIBUTING.md).

## License

This project is licensed under the Apache License, Version 2.0. See the [LICENSE](LICENSE) file for details. Versions released before the change from the MIT License, and third-party contributions merged before it, remain under the MIT License. See [LICENSE-MIT](LICENSE-MIT).
