# Review instructions

## Report these as Important, as well as functional bugs

- A violation of this repository's `CLAUDE.md`. Quote the rule
- A new public name, parameter or option that the PR description does not list
- A new hand-written public name, parameter or option with a word in the wrong
  case, unless it overrides or implements an existing one, or matches the same
  option on another client. In PascalCase and camelCase:
  - An initialism must be in capitals (`APIKey`, `UserID`), unless it starts a
    camelCase name
  - A product name that isn't an initialism must keep its capitals (`GitLab`)
- A behavior change that still applies with the PR's feature switched off
- A client-side copy of validation that the API does
- A new runtime check of an API response (including a model's tool input), or a
  new runtime type check of input the caller's types already cover, where the
  code could go on without it. This applies even in a language that doesn't
  enforce those types. A clearer error for a value that would fail anyway
  doesn't justify the check, and neither does being more idiomatic or more
  robust. This rule doesn't cover:
  - A null check on an optional value
  - A check on a value that decides a security or permission question
  - A tool runner parsing a model's tool input into the tool's declared type
  - A check before reading into an error body that may not be an object, where
    that read would otherwise throw. The fields it reads still pass through
    as-is
- Code that validates, reorders, defaults or drops part of a request the caller
  built
- Code that fails on an enum member, union variant or field this version does
  not know
- A fix made to only one copy of logic that exists in more than one place
- A behavior change with no test that fails before it and passes after
- A hand-written list of fields, variants or names that generated code also
  carries, where a missed member would cause a bug and no tripwire test fails
  when a member is missed
- A comment that restates the code, or that runs past three lines on a symbol
  that is not public
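
The rules on unknown enum members and tripwire tests can be hard to picture, so
here is a minimal sketch of both. `Status`, `STATUS_LABELS` and the three
functions are hypothetical names, not code from this repository, and returning
the raw string is only one way to tolerate an unknown member.

```php
<?php

declare(strict_types=1);

// Hypothetical: stands in for an enum the generator writes.
enum Status: string
{
    case Queued = 'queued';
    case Done = 'done';
}

// Hypothetical: a hand-written map that repeats the generated member values.
const STATUS_LABELS = ['queued' => 'Waiting', 'done' => 'Finished'];

// Report: from() throws a ValueError on a member this version does not know.
function parseStatusStrict(string $value): Status
{
    return Status::from($value);
}

// Tolerant: an unknown member passes through as the raw string.
function parseStatus(string $value): Status|string
{
    return Status::tryFrom($value) ?? $value;
}

/**
 * Tripwire helper: lists the enum values that STATUS_LABELS does not cover.
 *
 * @return list<string>
 */
function statusesWithoutLabel(): array
{
    $generated = array_map(fn (Status $s): string => $s->value, Status::cases());

    return array_values(array_diff($generated, array_keys(STATUS_LABELS)));
}
```

A test asserting that `statusesWithoutLabel()` is empty would fail as soon as
the enum gains a case that the hand-written map lacks.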

## Don't report these

- A missing runtime check of an API response, a missing runtime type check of
  input the caller's types cover, or missing client-side validation. Don't
  suggest one as an idiom or for robustness. The exceptions are:
  - A value that decides a security or permission question
  - A read into an error body that may not be an object, where that read would
    otherwise throw. The fields it reads still pass through as-is
- What an application can do to its own process, credentials or telemetry
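
The error-body exception is narrow. A rough sketch of it, where both function
names are hypothetical and the HTML body stands in for any non-object response:
the guard covers only the read that would throw, and it leaves the fields
unchecked.

```php
<?php

declare(strict_types=1);

// Hypothetical, unguarded: get_object_vars() throws a TypeError when the
// decoded body is not an object, for example an HTML page or a JSON string.
function errorFieldsUnguarded(string $rawBody): array
{
    return get_object_vars(json_decode($rawBody));
}

// Hypothetical, guarded: a non-object body yields no fields instead of throwing.
function errorFields(string $rawBody): array
{
    $body = json_decode($rawBody);
    if (!is_object($body)) {
        return [];
    }

    // No checks on the fields themselves: they pass through as-is.
    return get_object_vars($body);
}
```

With this shape, `errorFields('{"message":42}')` keeps `message` as the integer
`42` rather than rejecting or coercing it.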

## This repository's own rules

The generator writes everything in this file outside this section. Rules for
reviewing this repository's hand-written code go here, and a change anywhere
else in the file belongs in the generator.

### Report these as Important, as well as functional bugs

- A change to `src/Core/Concerns/SdkModel.php` or `src/Core/Conversion/`, which
  the generator writes
- A new `parse_str()` or `http_build_query()` call on a query string the SDK
  passes on. `parse_str()` renames keys such as `page.token` (to `page_token`),
  and both change how arrays and values are encoded
- `json_decode()` with `associative` set to true on JSON that is encoded again,
  whether as a request body or as a response body the SDK passes on, because an
  empty object `{}` is re-encoded as `[]`. Decode to `stdClass` instead
- A call to a function added after PHP 8.1, such as `ini_parse_quantity()`,
  `json_validate()`, `str_increment()`, `mb_str_pad()`, `array_find()` or
  `array_any()`. The package supports PHP 8.1 but CI runs 8.3, so a passing CI
  run doesn't rule out a function added in 8.2 or 8.3
- A change to a file in `src/Foundry/Services/` that its `Mantle` counterpart in
  `src/Bedrock/Services/` does not get, or the reverse, unless the platforms
  differ on that point
- A new test file for a class that already has one. A class under
  `src/Lib/<Area>/` with no test file gets one under `tests/Lib/<Area>/`
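
The query-string and JSON rules both guard against a lossy round trip. A minimal
sketch of what gets lost, assuming default PHP settings; the helper names and
every key except `page.token` are hypothetical.

```php
<?php

declare(strict_types=1);

// Hypothetical helper: parses a query string and builds it again.
function roundTripQuery(string $query): string
{
    parse_str($query, $params);

    return http_build_query($params);
}

// Hypothetical helper: decodes JSON and encodes it again.
function roundTripJSON(string $json, bool $associative): string
{
    $decoded = json_decode($json, $associative, flags: JSON_THROW_ON_ERROR);

    return json_encode($decoded, JSON_THROW_ON_ERROR);
}

// The dot becomes an underscore, and only the last repeated key survives.
echo roundTripQuery('page.token=abc&id=1&id=2'), "\n"; // page_token=abc&id=2

// Array keys gain indices, and %20 becomes +.
echo roundTripQuery('id[]=1&q=a%20b'), "\n"; // id%5B0%5D=1&q=a+b

// As an associative array, the empty object turns into an empty list.
echo roundTripJSON('{"metadata":{}}', true), "\n"; // {"metadata":[]}

// As stdClass, it stays an object.
echo roundTripJSON('{"metadata":{}}', false), "\n"; // {"metadata":{}}
```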

### Don't report these

- An `@internal` helper class declared in the file of its only user, unless it
  names a class from an optional package
- An `assert()` whose only job is to narrow a type for PHPStan, on a value the
  code already guarantees
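
A small sketch of the kind of `assert()` meant here, with a hypothetical
function name and on the assumption that PHPStan does not link the two string
calls by itself.

```php
<?php

declare(strict_types=1);

// Hypothetical: returns the text after the last slash, or the whole path.
function lastSegment(string $path): string
{
    if (!str_contains($path, '/')) {
        return $path;
    }

    // strrpos() returns int|false, but the check above rules out false.
    $position = strrpos($path, '/');
    assert($position !== false); // narrows the type only; it cannot fail here

    return substr($path, $position + 1);
}
```

Removing the `assert()` would not change what the function returns for any
input, which is what separates it from a runtime check.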
